---
title: Claude Fable 5.2
url: https://platform.claude.com/docs/en/models/fable-5-2/overview
description: "An overview of Claude Fable 5.2: what it's for, model IDs on every platform, context window, output limits, pricing, availability, and resources for building with it."
---

**Latest.** Released November 9, 2026.

For demanding reasoning and long-horizon agentic work

Model ID: `claude-fable-5-2`

Context window: 1M tokens · Max output: 128K tokens · Input pricing: $8 / MTok · Output pricing: $40 / MTok

[Announcement](https://www.anthropic.com/claude-fable-and-mythos-5-2) · [What’s new](https://platform.claude.com/docs/en/models/fable-5-2/whats-new-fable-5-2) · [Migration guide](https://platform.claude.com/docs/en/models/fable-5-2/migration-guide)

## Overview

Claude Fable 5.2 is built for demanding reasoning and long-horizon agentic work. Typical uses include agent sessions that run for hours, multistep deep research, and analysis carried through to a finished document, spreadsheet, or deck.

## Claude Fable 5.2 and Claude Mythos 5.2

[Claude Mythos 5.2](https://platform.claude.com/docs/en/models/mythos-5-2/overview) offers the same capabilities, specifications, and pricing as Claude Fable 5.2, but is available only to organizations verified through Anthropic’s verification programs, such as the [Cyber Verification Program](https://support.claude.com/en/articles/14604842). To request access, apply to the program that covers your use case, or contact your account team.

## How it compares

| Model | Context | Max output | Price / MTok | Latency | Thinking | Default effort | Knowledge cutoff |
| :---- | :---- | :---- | :---- | :---- | :---- | :---- | :---- |
| **Claude Fable 5.2** (this model) | 1M | 128K | $8 / $40 | Moderate | Adaptive (always on) | `high` | Jun 2026 |
| [Claude Opus 5.6](https://platform.claude.com/docs/en/models/opus-5-6/overview) | 1M | 128K | $4 / $20 | Moderate | Adaptive (always on) | `medium` | Oct 2026 |
| [Claude Sonnet 5.6](https://platform.claude.com/docs/en/models/sonnet-5-6/overview) | 1M | 128K | $2 / $10 | Fast | Adaptive (always on) | `medium` | Oct 2026 |
| [Claude Haiku 5.5](https://platform.claude.com/docs/en/models/haiku-5-5/overview) | 1M | 128K | From $0.10 / $0.50 | Fastest | Adaptive | `medium` | Jun 2026 |

* **Context:** 1M tokens is roughly 555k words or 2.5M Unicode characters on the current tokenizer (introduced with Claude Opus 4.7). Earlier models fit about 750k words in 1M tokens, or roughly 150k words in 200k tokens.
* **Max output:** Synchronous Messages API limit. On the Message Batches API, Claude Opus 5.5, Claude Opus 5, Claude Sonnet 5.5, Claude Sonnet 5, Claude Haiku 5.5, Claude Opus 4.8, Claude Opus 4.7, Claude Opus 4.6, and Claude Sonnet 4.6 support up to 300k output tokens with the `output-300k-2026-03-24` beta header.
* **Price / MTok:** Base input / output price per million tokens. Batch API requests are 50% off. Prompt caching reads cost 10% of the base input price (2.5% on Claude Fable 5.2, Claude Mythos 5.2, Claude Fable 5.1, and Claude Mythos 5.1; 5% on Claude Opus 5.6, Claude Opus 5.5, Claude Sonnet 5.6, and Claude Sonnet 5.5). See [Pricing](https://platform.claude.com/docs/en/about-claude/pricing) for the full list.
* **Latency:** Comparative latency, relative to the current lineup, as published in the models overview. Actual latency depends on prompt length, output length, and thinking effort.
* **Thinking:** Adaptive thinking lets the model decide how much to think, steered by effort. Extended thinking is the manual `budget_tokens` mode on earlier models.
* **Default effort:** The effort parameter’s default on the Claude API. Models without a value don’t support the parameter.
* **Knowledge cutoff:** The reliable knowledge cutoff, meaning the date through which the model’s knowledge is most extensive and reliable.
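
The ratios in the **Context** note give a quick way to size an input before sending it. This is a rough sketch that assumes those ratios scale linearly; actual token counts depend on the content. The `estimate_tokens` helper and the 300,000-word corpus are hypothetical.

```python
import math

# Approximate amounts of text that fit in 1M tokens, from the Context note.
WORDS_PER_MTOK_CURRENT = 555_000    # current tokenizer
CHARS_PER_MTOK_CURRENT = 2_500_000  # current tokenizer, Unicode characters
WORDS_PER_MTOK_EARLIER = 750_000    # models before the current tokenizer


def estimate_tokens(count: int, units_per_mtok: int) -> int:
    """Hypothetical helper: convert a word or character count to tokens.

    Assumption: the published ratio scales linearly. Rounds up.
    """
    return math.ceil(count * 1_000_000 / units_per_mtok)


words = 300_000  # hypothetical corpus size
print(estimate_tokens(words, WORDS_PER_MTOK_CURRENT))  # 540541
print(estimate_tokens(words, WORDS_PER_MTOK_EARLIER))  # 400000
```

Under these ratios, the same text takes about 35% more tokens on the current tokenizer (750 / 555 ≈ 1.35), so token budgets carried over from earlier models may need to be re-estimated.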

## Specifications

### Model IDs

| Platform | Model ID |
| :---- | :---- |
| Claude API | `claude-fable-5-2` |
| [Amazon Bedrock (bedrock-runtime)](https://platform.claude.com/docs/en/build-with-claude/claude-on-amazon-bedrock-legacy) | `global.anthropic.claude-fable-5-2` |
| [Claude Models on Google Cloud (Google managed)](https://platform.claude.com/docs/en/build-with-claude/claude-models-on-google-cloud/google-managed) | `claude-fable-5-2` |
| [Microsoft Foundry](https://platform.claude.com/docs/en/build-with-claude/claude-in-microsoft-foundry) | `claude-fable-5-2` |
| [Claude Platform on AWS](https://platform.claude.com/docs/en/build-with-claude/claude-platform-on-aws) | `claude-fable-5-2` |
| [Claude Models on Google Cloud (Anthropic managed)](https://platform.claude.com/docs/en/build-with-claude/claude-models-on-google-cloud/anthropic-managed) | `claude-fable-5-2` |
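
Only Amazon Bedrock (bedrock-runtime) uses a different ID, which is easy to miss in code that targets several platforms. A minimal sketch of a lookup: the model IDs come from the table, while the platform keys and the `model_id_for` helper are hypothetical names.

```python
# Values are the model IDs from the table; the keys are hypothetical labels.
MODEL_IDS = {
    "claude-api": "claude-fable-5-2",
    "bedrock-runtime": "global.anthropic.claude-fable-5-2",
    "google-cloud-google-managed": "claude-fable-5-2",
    "microsoft-foundry": "claude-fable-5-2",
    "claude-platform-on-aws": "claude-fable-5-2",
    "google-cloud-anthropic-managed": "claude-fable-5-2",
}


def model_id_for(platform: str) -> str:
    """Hypothetical helper: return the model ID, or raise on an unknown key."""
    if platform not in MODEL_IDS:
        raise ValueError(f"Unknown platform {platform!r}; expected one of {sorted(MODEL_IDS)}")
    return MODEL_IDS[platform]


print(model_id_for("bedrock-runtime"))  # global.anthropic.claude-fable-5-2
```

Raising on an unknown key, rather than falling back to the common ID, surfaces a configuration typo before any request is sent.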

### Pricing

| Feature | Value |
| :---- | :---- |
| Input | $8 / MTok |
| Output | $40 / MTok |
| [5m cache write](https://platform.claude.com/docs/en/build-with-claude/prompt-caching) | $10 / MTok |
| [1h cache write](https://platform.claude.com/docs/en/build-with-claude/prompt-caching) | $16 / MTok |
| [Cache read](https://platform.claude.com/docs/en/build-with-claude/prompt-caching) | $0.20 / MTok |
| [Batch API](https://platform.claude.com/docs/en/build-with-claude/batch-processing) | 50% discount on input and output |

[Full price list](https://platform.claude.com/docs/en/about-claude/pricing)
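
The following sketch shows how these rates combine into a per-request cost. The prices come from the table; the `estimate_cost` helper, its category names, and the token counts are hypothetical. Batch API requests are 50% off; check the full price list for how batching interacts with caching.

```python
from decimal import Decimal

# USD per million tokens, from the pricing table. Keys are hypothetical labels.
PRICE_PER_MTOK = {
    "input": Decimal("8"),
    "output": Decimal("40"),
    "cache_write_5m": Decimal("10"),
    "cache_write_1h": Decimal("16"),
    "cache_read": Decimal("0.20"),
}


def estimate_cost(tokens: dict[str, int], batch: bool = False) -> Decimal:
    """Hypothetical helper: sum tokens times rate for each category."""
    total = Decimal(0)
    for category, count in tokens.items():
        rate = PRICE_PER_MTOK[category]
        # Batch API requests are 50% off.
        if batch:
            rate /= 2
        total += rate * count / 1_000_000
    return total


uncached = {"input": 200_000, "output": 20_000}
cached = {"input": 10_000, "cache_read": 190_000, "output": 20_000}

print(f"{estimate_cost(uncached):.3f}")              # 2.400
print(f"{estimate_cost(uncached, batch=True):.3f}")  # 1.200
print(f"{estimate_cost(cached):.3f}")                # 0.918
```

The cached case excludes the earlier cost of writing the 190,000-token prefix, which at these rates is $1.90 for a 5m write or $3.04 for a 1h write.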

### Capabilities

| Feature | Value |
| :---- | :---- |
| [Context window](https://platform.claude.com/docs/en/build-with-claude/context-windows) | 1M tokens |
| Max output | 128K tokens |
| [Thinking](https://platform.claude.com/docs/en/build-with-claude/thinking) | Adaptive (always on) |
| [Default effort](https://platform.claude.com/docs/en/build-with-claude/effort) | `high` |
| Comparative latency | Moderate |
| Input → output | Text and images → text |
| Reliable knowledge cutoff | Jun 2026 |
| Training data cutoff | Jun 2026 |
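
Rather than hard-coding these values, you can look up the model’s entry at runtime with the [Models API](https://platform.claude.com/docs/en/api/models/list). A minimal sketch, using the `https://api.anthropic.com/v1/models` endpoint, the `limit` query parameter, the headers shown, an `ANTHROPIC_API_KEY` environment variable, and a response with a `data` array of entries keyed by `id`. Both helper functions are hypothetical.

```python
import json
import os
import urllib.request

# List Models endpoint with the `limit` parameter.
MODELS_URL = "https://api.anthropic.com/v1/models?limit=1000"


def build_models_request(api_key: str) -> urllib.request.Request:
    """Hypothetical helper: build (but do not send) the GET request."""
    # Authentication and API version headers.
    headers = {"x-api-key": api_key, "anthropic-version": "2026-10-21"}
    return urllib.request.Request(MODELS_URL, headers=headers)


def find_model(payload: dict, model_id: str):
    """Hypothetical helper: return the matching entry, or None if absent."""
    # Entries are listed under "data" and carry an "id" field.
    return next((m for m in payload.get("data", []) if m.get("id") == model_id), None)


api_key = os.environ.get("ANTHROPIC_API_KEY")
if api_key:  # only call the API when a key is configured
    with urllib.request.urlopen(build_models_request(api_key)) as response:
        entry = find_model(json.load(response), "claude-fable-5-2")
    print(json.dumps(entry, indent=2))
```

The sketch prints the whole entry instead of reading specific fields, so you can see which limit and capability fields the response includes.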

### Availability

| Feature | Value |
| :---- | :---- |
| [Status](https://platform.claude.com/docs/en/about-claude/model-deprecations) | Active (latest) |
| Released | November 9, 2026 |
| Retirement | Not sooner than November 9, 2027 |
| Platforms | Claude API, [Amazon Bedrock (bedrock-runtime)](https://platform.claude.com/docs/en/build-with-claude/claude-on-amazon-bedrock-legacy), [Claude Models on Google Cloud (Google managed)](https://platform.claude.com/docs/en/build-with-claude/claude-models-on-google-cloud/google-managed), [Microsoft Foundry](https://platform.claude.com/docs/en/build-with-claude/claude-in-microsoft-foundry), [Claude Platform on AWS](https://platform.claude.com/docs/en/build-with-claude/claude-platform-on-aws), [Claude Models on Google Cloud (Anthropic managed)](https://platform.claude.com/docs/en/build-with-claude/claude-models-on-google-cloud/anthropic-managed) |

## Good to know

* Adaptive thinking is always on and can’t be turned off. Control thinking depth with the [effort parameter](https://platform.claude.com/docs/en/build-with-claude/effort).
* Forced tool use (`tool_choice` types `any` and `tool`) returns a 400 error. See [Thinking and tool choice](https://platform.claude.com/docs/en/models/fable-5-2/whats-new-fable-5-2#thinking-and-tool-choice).
* Omit `temperature`, `top_p`, and `top_k`. See [Sampling parameters](https://platform.claude.com/docs/en/build-with-claude/thinking/reference/configuration#sampling-parameters) for the values that return a 400 error.
* Claude Fable 5.2 requires 30-day data retention and isn’t available under legacy zero data retention (Legacy ZDR) unless expressly authorized by Anthropic. See [Model-specific data retention requirements](https://platform.claude.com/docs/en/manage-claude/api-and-data-retention#model-specific-data-retention-requirements).
* Query limits and capabilities programmatically with the [Models API](https://platform.claude.com/docs/en/api/models/list).
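
The thinking, tool choice, and sampling rules above can be applied to a request body before it’s sent. A minimal sketch, assuming effort is set through `output_config.effort` (confirm the field in the effort documentation) and that no `thinking` field is needed because adaptive thinking is always on. The `prepare_request` helper and the sample request are hypothetical.

```python
import json

MODEL_ID = "claude-fable-5-2"
SAMPLING_PARAMS = {"temperature", "top_p", "top_k"}  # omit on this model
FORCED_TOOL_CHOICE = {"any", "tool"}                 # return a 400 error


def prepare_request(body: dict, effort: str = "high") -> dict:
    """Hypothetical helper: return a copy of `body` adapted for this model."""
    choice = body.get("tool_choice", {}).get("type")
    if choice in FORCED_TOOL_CHOICE:
        raise ValueError(f"tool_choice type {choice!r} is not supported")

    # Copy every field except the sampling parameters.
    prepared = {k: v for k, v in body.items() if k not in SAMPLING_PARAMS}
    prepared["model"] = MODEL_ID
    # Assumption: effort lives under output_config; other keys are preserved.
    prepared["output_config"] = {**body.get("output_config", {}), "effort": effort}
    return prepared


# Hypothetical request originally written for an earlier model.
earlier_request = {
    "max_tokens": 16_000,
    "temperature": 0.2,
    "messages": [{"role": "user", "content": "Summarize this report."}],
}
print(json.dumps(prepare_request(earlier_request, effort="medium"), indent=2))
```

The sketch drops sampling parameters but raises on forced tool use, because silently relaxing `tool_choice` would break a caller that depends on a tool being called.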

## Resources

<CardGroup cols={3}>
  <Card title="Prompting Claude Fable 5.2" icon="lightbulb" href="https://platform.claude.com/docs/en/build-with-claude/prompt-engineering/prompting-claude-fable-5-2">
    Behavioral differences and prompting patterns specific to Claude Fable 5.2.
  </Card>

  <Card title="Claude Fable 5.2 migration guide" icon="arrow-right" href="https://platform.claude.com/docs/en/models/fable-5-2/migration-guide">
    What changes when you move from Claude Fable 5.1 or from a Claude Opus model.
  </Card>

  <Card title="Preserved thinking" icon="brain" href="https://platform.claude.com/docs/en/build-with-claude/preserved-thinking">
    Editing earlier turns invalidates thinking blocks.
  </Card>

  <Card title="Adaptive thinking" icon="brain" href="https://platform.claude.com/docs/en/build-with-claude/thinking/adaptive">
    How adaptive thinking works. It’s the only thinking mode on Claude Fable 5.2.
  </Card>

  <Card title="Effort" icon="sliders" href="https://platform.claude.com/docs/en/build-with-claude/effort">
    The control for thinking depth, latency, and cost. Choose a level for each workload.
  </Card>

  <Card title="Refusals and fallback" icon="shield" href="https://platform.claude.com/docs/en/build-with-claude/refusals-and-fallback">
    Handle classifier refusals and retry on another Claude model.
  </Card>

  <Card title="Fast mode" icon="lightning" href="https://platform.claude.com/docs/en/build-with-claude/fast-mode">
    Faster output from Claude Fable 5.2 in Messages API requests, at premium pricing.
  </Card>
</CardGroup>

## Reference

<CardGroup cols={3}>
  <Card title="System prompt" icon="text" href="https://platform.claude.com/docs/en/release-notes/system-prompts/claude-fable-5-2">
    The system prompt Claude Fable 5.2 uses on claude.ai and the Claude apps.
  </Card>

  <Card title="System card" icon="file" href="https://www.anthropic.com/document/claude-fable-5-2-mythos-5-2-system-card">
    Safety evaluations and deployment decisions for Claude Fable 5.2 and Claude Mythos 5.2.
  </Card>

  <Card title="Pricing" icon="coins" href="https://platform.claude.com/docs/en/about-claude/pricing">
    Full price list, including batch discounts and prompt caching rates.
  </Card>

  <Card title="Model IDs and versioning" icon="fingerprint" href="https://platform.claude.com/docs/en/about-claude/models/model-ids-and-versions">
    How model IDs, aliases, and pinned snapshots work.
  </Card>

  <Card title="Model deprecations" icon="clock" href="https://platform.claude.com/docs/en/about-claude/model-deprecations">
    Lifecycle status and retirement commitments for every Claude model.
  </Card>
</CardGroup>